# math-proof

Two Claude Code skills for hard, research-level mathematics problems. Each
takes one problem stated in full, keeps everything it writes in a run folder,
switches Claude Code's web tools off for its run, and ends with a
self-contained `proof.md`.

**`/math-proof:solo`**: Claude works the problem itself, in your session, as
one long turn. It is instructed to write its plan and each intermediate result
to a notes file before reasoning further, so that a response cut off at the
output limit loses nothing already written. The lighter of the two; try it
first.

**`/math-proof:siege`** (multi-agent): your session does no mathematics itself;
it spends hours running rounds of sub-agents, each starting fresh. In each round
a judge writes a few self-contained questions, independent workers answer them
in parallel, and the judge keeps a ledger of what is proved, refuted and open.
When a worker's answer contains a complete proof (or disproof) of the goal the
judge set, two more workers check that exact text line by line before the judge
concludes. If the opening rounds do not get that far, later rounds send more
workers per round, most of them aimed at the one step the proof still lacks.
`proof.md` has a Status section saying plainly what is and is not proved.
Expect dozens of sub-agent runs, and well over a hundred if all fourteen rounds
run. On a subscription, check `/usage` before you start; on an API key, cap the
spend with `--max-budget-usd` in the unattended form below.

![How a siege run unfolds](assets/how-a-run-unfolds.png)
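The round structure can be sketched as a toy loop, only to show the control
flow. This is not the plugin's code: `judge_questions`, `worker`, `checker` and
`siege_loop` are hypothetical stubs, the question counts and the round in which
a proof appears are made up, the ledger is left out, and the workers run one
after another instead of in parallel.

```shell
# Hypothetical stub: the judge asks more questions from round 4 on,
# the default escalation round (the counts are made up).
judge_questions() {
  if [ "$1" -le 3 ]; then echo "q1 q2 q3"; else echo "q1 q2 q3 q4 q5"; fi
}

# Hypothetical stub: pretend only question q5 yields a complete proof.
worker() {
  if [ "$1" = q5 ]; then echo complete; else echo partial; fi
}

# Hypothetical stub: a checker accepts any answer marked complete.
checker() { [ "$1" = complete ]; }

# Run rounds until an answer passes two checks or the rounds run out.
siege_loop() {
  max_rounds=${1:-14}
  round=1
  while [ "$round" -le "$max_rounds" ]; do
    for question in $(judge_questions "$round"); do
      answer=$(worker "$question")
      # A complete answer is accepted only after both checks pass.
      if [ "$answer" = complete ] && checker "$answer" && checker "$answer"; then
        echo "concluded in round $round"
        return 0
      fi
    done
    round=$((round + 1))
  done
  echo "still open after $max_rounds rounds"
}
```

With these stubs, `siege_loop` prints `concluded in round 4`, while
`siege_loop 2` stops early and prints `still open after 2 rounds`.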

With either skill, `proof.md` is the model's own account, and any result it cites from
the literature is quoted from memory: read it critically. Full instructions:
[skills/solo/SKILL.md](skills/solo/SKILL.md) and
[skills/siege/SKILL.md](skills/siege/SKILL.md); the sub-agents are defined in
[agents/](agents/).

## Install

```
/plugin install math-proof@claude-plugins-official
```

Needs Claude Code 2.1.280 or later and, for `siege`, Python 3.7 or later on
your PATH as `python3` or `python` (no extra packages). After installing, add
this `"env"` block once to `~/.claude/settings.json` (or to
`.claude/settings.json` in the directory you run from, to limit it to that
directory). In order, the three settings allow long responses, keep sub-agents
in the foreground by turning background tasks off, and give a silent worker
four hours before it is cut off. They affect every session that reads the file,
so remove them when you stop using the plugin.

```json
{
  "env": {
    "CLAUDE_CODE_MAX_OUTPUT_TOKENS": "128000",
    "CLAUDE_CODE_DISABLE_BACKGROUND_TASKS": "1",
    "CLAUDE_ASYNC_AGENT_STALL_TIMEOUT_MS": "14400000"
  }
}
```
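If the settings file already has other keys, the block has to be merged in
rather than pasted over it. A minimal sketch, assuming the file is plain JSON;
`find_python` and `merge_env` are hypothetical helpers, not part of the plugin.

```shell
# Hypothetical helper: print the first interpreter that is Python 3.7 or later.
find_python() {
  for py in python3 python; do
    if command -v "$py" >/dev/null 2>&1 &&
       "$py" -c 'import sys; sys.exit(0 if sys.version_info >= (3, 7) else 1)'; then
      echo "$py"
      return 0
    fi
  done
  echo "no Python 3.7 or later on PATH" >&2
  return 1
}

# Hypothetical helper: add the three settings to the file given as $1,
# keeping every other key. Assumes the file, if present, is plain JSON.
merge_env() {
  py=$(find_python) || return 1
  "$py" - "$1" <<'EOF'
import json
import os
import sys

path = sys.argv[1]
settings = {}
if os.path.exists(path):
    with open(path) as f:
        settings = json.load(f)

settings.setdefault("env", {}).update({
    "CLAUDE_CODE_MAX_OUTPUT_TOKENS": "128000",
    "CLAUDE_CODE_DISABLE_BACKGROUND_TASKS": "1",
    # Four hours in milliseconds: 14400000.
    "CLAUDE_ASYNC_AGENT_STALL_TIMEOUT_MS": str(4 * 60 * 60 * 1000),
})

os.makedirs(os.path.dirname(path) or ".", exist_ok=True)
with open(path, "w") as f:
    json.dump(settings, f, indent=2)
    f.write("\n")
EOF
}
```

For example, `merge_env .claude/settings.json` applies the settings to the
current directory only. The file is rewritten in place, so keep a copy if its
formatting matters to you.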

## Use

Start Claude Code in an empty working directory (one directory per problem, one
run at a time):

```
claude --model claude-opus-5-5 --effort high
> /math-proof:solo <the complete problem statement, or the path of a file holding it>
```

`/math-proof:siege <…>` is started the same way. `solo` writes under
`./math-proof-solo/` and `siege` under `./math-proof-run/`; the session says
where `proof.md` is when it finishes. In the default permission mode Claude Code
asks you to approve file writes and the `siege` judge's shell commands (short
Python checks and file copies), so stay within reach or use the unattended form
below. Apart from those approvals, type nothing while it runs. While `siege`
runs, `state.md` in the run
folder shows the current round, and if the judge proves its goal and goes
after a stronger one, the result already proved is copied to `result-so-far.md`.
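Since the session itself should be left alone, progress is easier to watch from
a second terminal. A small sketch, assuming all three files end up somewhere
under the run folder; `siege_status` is a hypothetical helper.

```shell
# Hypothetical helper: report which progress files exist under the run folder.
siege_status() {
  run_dir=${1:-./math-proof-run}
  if [ ! -d "$run_dir" ]; then
    echo "no run folder at $run_dir" >&2
    return 1
  fi
  for name in state.md result-so-far.md proof.md; do
    # Assumption: each file is inside the run folder; search at any depth.
    found=$(find "$run_dir" -name "$name" | head -n 1)
    echo "$name: ${found:-not written yet}"
  done
}
```

It only reads the folder; `cat math-proof-run/state.md` then shows the current
round.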

If a run stops (an error, a closed terminal, a usage limit, Ctrl-C), enter the
same `/math-proof:…` line again in the same directory, not a free-form message.
That reloads the skill's instructions and permissions, and the run continues
from its folder with the settings it started with.
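One way to be sure the line is repeated exactly is to save it the first time.
A sketch, assuming `claude` accepts the slash-command line as its opening prompt
argument; `math_proof` and the file `.math-proof-line` are hypothetical.

```shell
# Hypothetical helper: the first call saves the line, later calls reuse it.
math_proof() {
  saved=.math-proof-line   # hypothetical file, one per problem directory
  if [ ! -f "$saved" ]; then
    if [ -z "${1:-}" ]; then
      echo "usage: math_proof '/math-proof:solo problem.md'" >&2
      return 2
    fi
    printf '%s\n' "$1" > "$saved"
  fi
  # Assumption: the line can be passed as the opening prompt argument.
  claude --model claude-opus-5-5 --effort high "$(cat "$saved")"
}
```

Start with `math_proof '/math-proof:solo problem.md'`; after an interruption,
`math_proof` with no argument in the same directory sends the saved line again.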

Options go before the problem: `DIR=path` picks another run folder, and
`siege` takes settings such as `MAX_ROUNDS=8` (its SKILL.md lists them). To
change a sub-agent's thinking effort, copy its file from [agents/](agents/)
into `~/.claude/agents/`, leave its `name:` line unchanged, and edit the
`effort:` line; your copy takes precedence over the plugin's.
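The copy-and-edit step can be sketched as below, assuming the agent file opens
with front matter that has an unindented `effort:` line; `set_agent_effort` is
a hypothetical helper.

```shell
# Hypothetical helper: copy agent file $1 into the user agents folder
# (or into $3, if given) with its effort set to $2.
set_agent_effort() {
  src=$1
  level=$2
  dest_dir=${3:-$HOME/.claude/agents}
  mkdir -p "$dest_dir"
  # Assumption: `effort:` starts a front-matter line after line 1.
  # The range ends at the first match, so `name:` and the body are untouched.
  sed "1,/^effort:/s/^effort:.*/effort: $level/" "$src" \
    > "$dest_dir/$(basename "$src")"
}
```

Call it as `set_agent_effort agents/<file> high`, with `<file>` one of the
files in [agents/](agents/). Deleting the copy restores the plugin's setting.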

To run unattended, put the problem in a file (likewise for `solo`):

```
claude -p "/math-proof:siege problem.md" --model claude-opus-5-5 --effort high \
  --dangerously-skip-permissions
```

With an API key, adding `--max-budget-usd <amount>` to that `-p` command stops
the run once that much has been spent; running the same command again resumes it.

**Caution:** `siege`'s judge runs model-written Python through Claude Code's
shell tool on your machine. Use `--dangerously-skip-permissions` only in a
disposable container or VM, as a non-root user; otherwise approve its commands
by hand.
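A minimal sketch that combines the unattended command, the budget cap and a
non-root check; `siege_unattended` is a hypothetical wrapper. It cannot tell
whether it is inside a disposable container or VM, so that part is still up to
you.

```shell
# Hypothetical wrapper: $1 is the problem file, $2 the budget in US dollars.
siege_unattended() {
  problem=$1
  budget=$2
  if [ "$(id -u)" -eq 0 ]; then
    echo "refusing to skip permissions as root" >&2
    return 1
  fi
  if [ ! -f "$problem" ]; then
    echo "no such problem file: $problem" >&2
    return 1
  fi
  claude -p "/math-proof:siege $problem" --model claude-opus-5-5 --effort high \
    --max-budget-usd "$budget" --dangerously-skip-permissions
}
```

The wrapper deliberately does not retry: if the cap applies per invocation (an
assumption worth checking), an automatic resume loop would keep spending past it.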

## License

Apache-2.0; see [LICENSE](LICENSE).
