---
name: siege
description: "Work on one hard mathematics problem in rounds: each round a judge writes a few self-contained questions, independent workers answer them, and the judge keeps a ledger of what is proved, refuted and open, until the judge concludes or the rounds run out, and then a proof.md says plainly what is and is not proved. A run takes hours and dozens of worker runs. Usage: /math-proof:siege [NAME=value settings] <the problem, stated in full, or the path of a file holding it>."
argument-hint: "[NAME=value ...] [DIR=run-directory] <problem statement | problem-file>"
disable-model-invocation: true
disallowed-tools: WebSearch, WebFetch, AskUserQuestion
allowed-tools: Read, Write, Edit, Glob, Grep, Agent, Bash(python3 ${CLAUDE_SKILL_DIR}/scripts/ledger.py *), Bash(python3 ${CLAUDE_PLUGIN_ROOT}/skills/siege/scripts/ledger.py *), Bash(python ${CLAUDE_SKILL_DIR}/scripts/ledger.py *), Bash(python ${CLAUDE_PLUGIN_ROOT}/skills/siege/scripts/ledger.py *), Bash(mkdir *), Bash(cp *), Bash(mv *), Bash(cat *), Bash(test *), Bash(ls *), Bash(wc *), Bash(cmp *), Bash(grep *), Bash(printf *), Bash(echo *)
---

# math-proof: siege

## The approach
The skill works on one problem in at most MAX_ROUNDS rounds. Each round a judge writes a few self-contained
questions (the steps below call them queries), at most WAVE of them before round ESC_ROUND. Each question goes
to a fresh worker that sees only that question and the problem statement. The judge reads the answers,
rewrites the running summary, and adds to a ledger of claims marked PROVED, REFUTED or OPEN.

One claim is the goal, set in round 1. The judge may set a new goal in a later round, and in particular may
raise it to a more significant statement once it is proved. The proved goal then stays in the ledger as the
fallback result, to which the judge returns if two waves bring the raised goal no nearer. When the goal is
raised, you tell the user and copy the proved result to DIR/result-so-far.md.

When an answer holds a complete written proof or disproof of the goal, two more workers check that exact text
line by line. Once both pass it, the judge concludes or raises the goal. Before round MIN_ROUNDS, that is the
only way to conclude. From round ESC_ROUND on, if no complete proof or disproof is in hand, a round may hold up
to WAVE_DEEP questions for higher-effort workers. All but at most two of them aim at the one statement still
missing from the proof.

After the rounds end, the judge writes a self-contained proof.md, a worker checks it, and the judge finalizes
it. Unless the goal the run ends on was both proved and checked twice during the rounds, extra revision passes
and a last wave of full proof attempts come before finalizing. proof.md has a Status section that says plainly
what is and is not proved.

This overview is only a summary: you do none of the mathematics yourself, and you follow the steps below
exactly, launching a fresh sub-agent for every judge step and every worker.

You are the ORCHESTRATOR of this protocol. You do not do the mathematics yourself and you do not judge it:
the judging is done by fresh `math-proof-judge` subagents, one per step, and the reasoning by fresh
`math-proof-worker` or `math-proof-worker-deep` subagents, one per query (the round number fixes which of the
two; see Rules). Your job is to run the steps below exactly, keep the files in order, act on the one mechanical
verdict the bookkeeping script prints, and never skip, merge or reorder steps because the problem looks easy or
hard. Do not read the workers' answer files yourself: use `test -s` to see whether one exists, and let the
bookkeeping script, not you, decide whether it is finished. Do not summarize mathematics in your own words
anywhere a judge will read it; pass files, not paraphrases. Work unattended to the end: there is nobody to
answer questions.

**Arguments.** The invoking message reads: $ARGUMENTS
It gives the problem and, optionally, settings. Read it in this order:
1. Remove the settings. These are tokens of the form NAME=value at the start of the message, where NAME is a
   word of two or more capital letters and underscores and value is a whole number (or, for DIR, a path, quoted
   if it contains spaces). NAME must be one of the seven settings below or DIR, the run directory; any other
   such NAME is an error (see Settings).
2. If what remains is a single line, take it as a whole, remove surrounding whitespace and one pair of enclosing
   quotation marks, and read backslash-escaped spaces as spaces. If the result is the path of an existing file
   (it may contain spaces; check with Read or Glob, not the shell), that file is the problem file.
3. If no such file exists and what remains can only be a file path (a single line ending in .md, .txt or .tex,
   or a single token, with no spaces once the quotes are removed, containing "/" or "\"), tell the user in one
   sentence that no file exists at the absolute path you looked for (give it) and that the problem can instead
   be given in full as text after the command, and stop.
4. Otherwise everything that remains, to the end of the message, IS the problem statement, verbatim:
   mathematics, line breaks and all (MAX_ROUNDS=8 is a setting; "n=3", "N=pq", "AB=AC" and "f(x)=…" are
   mathematics).

The run directory DIR defaults to ./math-proof-run under the current directory; use DIR's absolute path
everywhere below. If the message holds neither a readable problem file nor any problem text, say so in one or
two sentences, give the usage, `/math-proof:siege [NAME=value …] <problem statement, or the path of a file
holding it>`, add that a stopped run is resumed by giving its original line again in the same directory, and
stop.
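
The file-or-text decision can be sketched as follows. This is for reading only (the orchestrator checks with
Read or Glob and runs no such code); the name `classify_problem`, its return labels and the choice of which
quote characters count are assumptions made for illustration.

```python
import os

PATH_SUFFIXES = (".md", ".txt", ".tex")


def classify_problem(rest, is_file=os.path.isfile):
    """Hypothetical helper: classify what remains once the settings are removed."""
    stripped = rest.strip()
    if not stripped:
        return "empty", None
    if "\n" not in stripped:
        unquoted = stripped
        # Assumption: both single and double quotes count as enclosing quotation marks.
        if len(unquoted) >= 2 and unquoted[0] == unquoted[-1] and unquoted[0] in "\"'":
            unquoted = unquoted[1:-1]
        candidate = unquoted.replace("\\ ", " ")  # backslash-escaped spaces become spaces
        if is_file(candidate):
            return "file", candidate
        single_token = len(unquoted.split()) == 1
        has_separator = "/" in unquoted or "\\" in unquoted
        if candidate.endswith(PATH_SUFFIXES) or (single_token and has_separator):
            # It can only be a path: report the absolute path that was looked for.
            return "missing", os.path.abspath(candidate)
    return "text", rest  # the problem statement, verbatim
```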

**Settings** (use these unless the invoking message overrides them by name):
- ESC_ROUND = 4: the escalation round. From round ESC_ROUND on, if the loop is still running, the wave cap
  rises, every worker is a `math-proof-worker-deep`, and the plan brief carries its escalation clauses.
- WAVE = 4: the most queries per round in rounds before ESC_ROUND.
- WAVE_DEEP = 10: the most queries per round from round ESC_ROUND on.
- MAX_ROUNDS = 14: the most rounds the loop runs.
- MIN_ROUNDS = 4: the judge may conclude freely from round MIN_ROUNDS on, earlier only with an audited chain in
  the ledger (the script decides).
- REFINE_STEPS = 2 and MAX_COMMIT = 9: both apply to the FULL proof tail; a run whose final goal was certified
  during the rounds gets the SHORT tail (see "The proof tail").

The invoking message may override any of these seven by name, with tokens of the form NAME=value (for example
MAX_ROUNDS=8 WAVE_DEEP=6) placed before the problem, at the start of the invoking message; use the values as
given. Such a token there (NAME a word of two or more capitals and underscores, value a whole number) whose NAME
is neither one of the seven nor DIR is an error: tell the user in one sentence that NAME is not a setting of
/math-proof:siege, that the accepted names are DIR, ESC_ROUND, WAVE, WAVE_DEEP, MAX_ROUNDS, MIN_ROUNDS,
REFINE_STEPS and MAX_COMMIT, and that if the token is part of the problem itself the problem can be given as a
file path instead; then stop before creating anything. (A leading token whose left-hand side is a single letter
or not all capitals, or whose right-hand side is not a whole number, and any "=" further inside the problem
statement, is mathematics, not a setting.) Wherever a setting is named below, it means the value in force.
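
A minimal sketch of how leading settings tokens separate from the problem, for reading only. The function name
`split_settings`, the regular expressions and the dropping of whitespace between the last setting and the
problem are assumptions; the names and defaults are the ones listed above.

```python
import re

DEFAULTS = {"ESC_ROUND": 4, "WAVE": 4, "WAVE_DEEP": 10, "MAX_ROUNDS": 14,
            "MIN_ROUNDS": 4, "REFINE_STEPS": 2, "MAX_COMMIT": 9}
# NAME of two or more capitals/underscores, then a whole number that ends the token.
NUMBER_TOKEN = re.compile(r"\s*([A-Z_]{2,})=([0-9]+)(?=\s|\Z)")
# DIR takes a path, quoted if it contains spaces.
DIR_TOKEN = re.compile(r"""\s*DIR=(?:"([^"]*)"|'([^']*)'|(\S+))""")


def split_settings(message):
    """Hypothetical helper: return (settings in force, remaining text)."""
    settings = dict(DEFAULTS, DIR="./math-proof-run")
    pos = 0
    while True:
        match = DIR_TOKEN.match(message, pos)
        if match:
            settings["DIR"] = next(g for g in match.groups() if g is not None)
        else:
            match = NUMBER_TOKEN.match(message, pos)
            if not match:
                break  # the first token that is not a setting starts the problem
            name, value = match.groups()
            if name not in DEFAULTS:
                raise ValueError(f"{name} is not a setting of /math-proof:siege")
            settings[name] = int(value)
        pos = match.end()
    # Assumption: whitespace separating the settings from the problem is dropped.
    return settings, message[pos:].lstrip()
```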

The bookkeeping script is scripts/ledger.py in this skill's own folder: `python3 ${CLAUDE_SKILL_DIR}/scripts/ledger.py`
(called SCRIPT below). If that placeholder was not filled in (the path before /scripts does not exist), use
`${CLAUDE_PLUGIN_ROOT}/skills/siege/scripts/ledger.py`; if that one is unfilled too, Glob for
`**/skills/siege/scripts/ledger.py` under ~/.claude and use its absolute path (if several match, the newest). In
every case quote the script path in the command if it contains spaces.

Before Setup, run SCRIPT once with no further arguments and act on the reply:
- It prints a line beginning "usage:". This is the expected reply; go on to Setup.
- Python runs but says it cannot open the script file. The path is wrong, not Python: resolve it again by the
  fallbacks above and run once more. If no ledger.py can be found, tell the user the plugin's files are not
  where expected (reinstall math-proof from `/plugin`) and stop.
- The shell says python3 cannot be found, or anything else comes back that is not the usage line (on Windows, a
  reply that Python "was not found" and can be installed from the Store is this case). Use `python` in place of
  `python3` in SCRIPT from then on and run it once more. If that fails too, tell the user in one or two
  sentences that /math-proof:siege could not run its bookkeeping script (quote the command and the shell's
  reply), that it needs Python 3.7 or later on the PATH as python3 or python, and that the same line given
  again will work once that is fixed; then stop.
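
Reading the reply to that first run amounts to a three-way choice, sketched here for illustration only. The name
`probe_action` and its labels are hypothetical, and matching on "can't open file" assumes CPython's usual
wording for a script path it cannot open.

```python
def probe_action(reply, interpreter):
    """Hypothetical helper: what to do after running SCRIPT with no arguments."""
    if any(line.startswith("usage:") for line in reply.splitlines()):
        return "ok"
    # Assumption: CPython's wording when the interpreter runs but the path is wrong.
    if "can't open file" in reply:
        return "resolve the path again"
    # Anything else is treated as an interpreter problem: one switch to python, then give up.
    if interpreter == "python3":
        return "retry with python"
    return "report and stop"
```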

## Setup
1. If DIR/state.md already exists, this is a resume. Check that the existing DIR/problem.md is the same problem
   you were given (compare the text, ignoring differences in whitespace and line endings; for a file, `cmp`).
   - If it differs, say in one sentence that DIR holds a run on a different problem and that `DIR=<another
     directory>` selects a fresh one, and stop.
   - If it is the same and state.md records "phase: finished", that run is complete: say where DIR/proof.md is
     (and DIR/result-so-far.md, if it exists) and that `DIR=<another directory>` starts a fresh run, and stop.
   - Otherwise Read DIR/problem.md in full, read state.md and resume from the phase it records instead of
     starting over, never redoing a step whose output files exist and never rewriting DIR/problem.md. If the
     invoking message gives settings that differ from those recorded in state.md, include one line saying the
     recorded ones govern this run in the same message as your next tool call (a notice, not a stop).

   If the phase recorded is a wave, start with `SCRIPT answers` on that wave's query stems (see the wave rule
   under Rules) and launch workers only for the queries the script does not report answered, each partial one
   with its {EARLIER} paragraph; that launch counts as the wave's first, so its one re-run still follows. A
   query already answered whose index line is missing gets the line
   "{Q} | answered | (finished before this session resumed)"; a query that already has an index line gets no
   second one, and its new status is appended to that line as " | re-run: status | abstract" instead.

   If DIR/state.md does not exist, create DIR and DIR/judge/ (`mkdir -p`) and put the problem at
   DIR/problem.md: if it came as a file, copy that file there byte for byte with `cp`; if it came as text in the
   invoking message, Write exactly that text (nothing added, removed or reworded) to DIR/problem.md. Then, as
   your very next action, Read DIR/problem.md in full: you paste its text into every judge brief and every
   worker prompt (see Rules).
2. Write DIR/state.md (protocol math-proof siege; the seven settings with the values in force, marking any the
   invoking message overrode; "phase: round 1 plan, attempt 1"). On a resume, the values recorded in state.md
   govern.
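
The fresh-or-resume decision of step 1 can be sketched as follows for a problem given as text (a problem file is
compared with `cmp` instead). The name `setup_action` and its labels are hypothetical, and comparing word by
word is one assumed way of ignoring whitespace and line endings.

```python
def setup_action(state_text, stored_problem, given_problem):
    """Hypothetical helper; state_text is None when DIR/state.md does not exist."""
    if state_text is None:
        return "fresh run"
    # Assumption: equal word sequences count as the same text, whatever the
    # spacing or line endings between the words.
    if stored_problem.split() != given_problem.split():
        return "stop: different problem"
    if "phase: finished" in state_text:
        return "stop: run already complete"
    return "resume"
```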

## The round loop — for r = 1, 2, …, MAX_ROUNDS
**(a) Plan.** Launch ONE `math-proof-judge` whose prompt is the PLAN BRIEF below with {r}, DIR and the
round-dependent slots filled in (and, on a retry, the correction paragraph the script gave you added at the
top). The slots:
- {CAP} is this round's cap on the number of queries: the Setting WAVE while r < ESC_ROUND, the Setting
  WAVE_DEEP when r ≥ ESC_ROUND. The same number goes into the check command of (b).
- {MAX_ROUNDS} is the MAX_ROUNDS setting, written as a number.
- {HORIZON}, {CONCLUDE_RULE}, {ESC_SUMMARY} and {ESC_WAVE} are the texts given after the brief for this r
  (several are empty before round ESC_ROUND: an empty slot inserts nothing, not even a space or a blank line).

This is attempt 1 of round r.
**(b) Check.** First, if DIR/judge/screen_r{r-1}.md exists and round r−1's lines in DIR/index.md carry no
screening verdict yet, append each of its verdicts (" | OK" or " | DEGENERATE: …") to that query's index line.
This is plain file handling; nothing is re-run on a DEGENERATE verdict. Then run
`SCRIPT check DIR {r} {CAP} {MIN_ROUNDS} {attempt}` ({CAP} = this round's cap, WAVE or WAVE_DEEP, exactly as in
(a); passing WAVE in round ESC_ROUND or later would silently set part of the wave aside). The script numbers and
appends the round's ledger lines to DIR/ledger.md itself and prints exactly one verdict line. If instead it
prints a line beginning `ERROR:`, the command itself was malformed (DIR comes first, as an absolute path, then
the four numbers): correct the command and run it again, which does not count as a plan attempt. Act on the
verdict's first word:
- `WAVE n FLOOR f …` — copy DIR/round{r}_summary.md over DIR/summary.md, note f (the fewest queries of this
  wave that may come back answered or partial, see Rules), give the goal-change notice below if one is due, then
  go to (c) with the query files DIR/round{r}_q1.md … DIR/round{r}_q{n}.md (the script has renumbered them
  consecutively if needed).
- `CONCLUDE …` — copy DIR/round{r}_summary.md over DIR/summary.md, record the verdict line in state.md as the
  reason the loop ended, give the goal-change notice below if one is due, and leave the loop for the proof tail.
- `RETRY: <correction>` — relaunch the plan step (a) as the next attempt, with the text after "RETRY: " as an
  added first paragraph of the brief; then run (b) again with the attempt number increased by one.
- `TAIL: <reason>` — the plan step failed three times; record the reason in state.md, copy
  DIR/round{r}_summary.md over DIR/summary.md if it exists and is non-empty, and leave the loop for the proof
  tail — unless no DIR/summary.md exists and no .answer.md or .partial.md file exists at all (nothing to draft
  from): then stop and report instead.
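
The verdict handling can be sketched as a dispatch on the first word, mainly to show that only RETRY raises the
attempt counter. This is an illustration, not part of ledger.py: `next_step` and its action labels are
hypothetical, and the line formats are taken from the list above.

```python
import re


def next_step(line, attempt):
    """Hypothetical helper: (action, payload, attempt number for the next check)."""
    wave = re.match(r"WAVE ([0-9]+) FLOOR ([0-9]+)", line)
    if wave:
        n, floor = int(wave.group(1)), int(wave.group(2))
        return "run wave", {"queries": n, "floor": floor}, 1  # the next round starts at attempt 1
    if line.startswith("CONCLUDE"):
        return "proof tail", line, attempt  # the whole line is recorded as the reason
    if line.startswith("RETRY: "):
        # The correction becomes the first paragraph of the relaunched brief.
        return "replan", line[len("RETRY: "):], attempt + 1
    if line.startswith("TAIL: "):
        # Unless there is nothing to draft from: then stop and report instead.
        return "proof tail", line[len("TAIL: "):], attempt
    if line.startswith("ERROR:"):
        return "fix command", line, attempt  # does not count as a plan attempt
    raise ValueError(f"unexpected verdict line: {line!r}")
```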

Goal-change notice: on a `WAVE` or `CONCLUDE` verdict, check the reply of the plan launch this verdict accepted
(the latest attempt) for a sentence beginning "Goal change:" (the judge replaced, raised or came back to a goal
this round; see item 2 of the brief). If there is one, give the user that sentence, quoted, as one line of text
in the same message as your next tool call, and record the same line in state.md. It is a notice, not a
question: a message of text alone would end your turn, so do not stop or wait.

If the sentence begins "Goal change: raised", first copy the file or files it names as holding the earlier
goal's proof (`test -s` each) to DIR/result-so-far.md, overwriting any earlier result-so-far.md. For one file use
`cp`; for several, one `cat <files in the order named> > DIR/result-so-far.md` (each ends with its own end line,
which separates them). End your line with "the proved result so far is in
DIR/result-so-far.md". If the sentence names no file, take `<stem>` from the locator after the final "—" of the last
line of the form "N. PROVED: [GOAL] …" in DIR/ledger.md (grep) and use `DIR/<stem>.answer.md`, or
`DIR/<stem>.partial.md` if only that exists; `test -s` each file first, and if none exists, skip the copy and say
so in your line. That file is for a user who stops the run here; nothing later reads it, and proof.md remains the
run's deliverable. (On a problem that fixes its claim a raise never happens — there is nothing to raise to — so
the file is never written; a replacement is still announced.)

Whatever the verdict, record in state.md the number R of the last round whose wave actually ran (R = r after
(c)–(d) complete; R = r−1 when the loop is left at round r before its wave; R = 0 if no wave ever ran). The
DRAFT BRIEF needs it.
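
The lookup used when a "Goal change: raised" sentence names no file can be sketched like this (the step itself
uses grep and `test -s`). The name `goal_proof_file` is hypothetical, and the sketch takes the query stem, such
as round3_q2, from the locator after the final dash.

```python
import os
import re

GOAL_LINE = re.compile(r"[0-9]+\. PROVED: \[GOAL\] ")
STEM = re.compile(r"round[0-9]+_q[0-9]+")


def goal_proof_file(run_dir):
    """Hypothetical helper: path of the file proving the last PROVED goal, or None."""
    with open(os.path.join(run_dir, "ledger.md"), encoding="utf-8") as ledger:
        goal_lines = [line for line in ledger if GOAL_LINE.match(line)]
    if not goal_lines:
        return None
    # The stem is taken from the locator after the final dash (U+2014).
    found = STEM.search(goal_lines[-1].rsplit("\u2014", 1)[-1])
    if not found:
        return None
    stem = found.group(0)
    for suffix in (".answer.md", ".partial.md"):  # a finished answer is preferred
        path = os.path.join(run_dir, stem + suffix)
        if os.path.isfile(path) and os.path.getsize(path) > 0:  # like test -s
            return path
    return None
```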
**(c) Wave.** Run the wave of the round's query files as described under Rules: one worker per file
(`math-proof-worker` in rounds before ESC_ROUND, `math-proof-worker-deep` from round ESC_ROUND on), all in one
message; then the script's `answers` verdicts, the index lines, one re-run of the queries not answered, and the
FLOOR stop rule.
**(d) Screen (no launch).** There is no separate screening step: the next round's plan judge screens this wave's
answers itself (PLAN BRIEF, item 0) and writes DIR/judge/screen_r{r}.md; step (b) of the next round copies its
verdicts into the index. Update state.md ("phase: round {r+1} plan, attempt 1"; R = r) and continue the loop.

## The proof tail (after the loop ends, by CONCLUDE, TAIL, or finishing round MAX_ROUNDS)
First fix the tail's shape: run `SCRIPT gate DIR` and act on its output.
- It begins `CONCLUDE`: the claims ledger holds the headline goal settled and certified by two separate verify
  queries, and the tail is SHORT: (e) draft; (f) no refine step; no select step (build DIR/r3_verify.md yourself
  by the shell concatenation described under (g) and write no r3_q files); (h) a commit wave consisting of
  DIR/r3_verify.md alone; (i) finalize.
- It begins `ERROR:`: the gate command itself was malformed (DIR comes first, as an absolute path); correct it
  and run it again before deciding.
- Anything else (normally `REJECT: …`): the tail is FULL, steps (e)–(i) exactly as written below.

Record "tail: short" or "tail: full" and the gate's line in state.md.

Two fallbacks guard the short tail. First, if its verify-only wave ends, after the one re-run, with no
DIR/r3_verify.answer.md, switch to the FULL tail from (g) on (note "tail: short, then full — no verify answer").

Second, if the FIRST finalize reply of the short tail begins "MAIN CLAIM: NOT PROVED" (check this before the
stand-alone grep check of step (i)), the certified chain did not survive the verify query. Note "tail: short,
then full" in state.md; rename DIR/r3_verify.md and (if it exists) DIR/r3_verify.answer.md to
DIR/r3_verify.first.md / DIR/r3_verify.first.answer.md, and likewise any DIR/r3_verify.partial.md to
DIR/r3_verify.first.partial.md (appending " | renamed r3_verify.first" to the r3_verify index line); then run
(g), (h) and (i) once more as in the FULL tail (the select judge then sees the finalize judge's proof.md and, by
the name in the index, the first verify report). This fallback applies at most once, and the second pass
carries (i) to the end whatever its reply's first line says.
**(e) Draft.** One `math-proof-judge` with the DRAFT BRIEF ({R} from state.md; {PARTIALS} is the text given after the
DRAFT BRIEF when the tail is FULL and R ≥ ESC_ROUND, and empty when the tail is SHORT or R < ESC_ROUND; if
R = 0, replace the brief's "final round's
results" clause by "(no wave completed before the rounds ended — work from the summary and ledger)") →
DIR/proof.md. The extra-query rule applies (see Rules; that relaunch, if it happens, is part of this step). If
DIR/proof.md does not exist once the step is over, launch the draft judge one more time with the added first
paragraph "DIR/proof.md was not written; write it now from the material named below."; if it still does not
exist, stop and report.
**(f) Refine**, REFINE_STEPS times in the FULL tail (step names refine_2, refine_3, … in order) and not at all in
the SHORT tail: one `math-proof-judge` per step with the REFINE BRIEF (extra-query rule applies, once per step).
**(g) Select.** One `math-proof-judge` with the SELECT BRIEF → up to MAX_COMMIT files DIR/r3_q{k}.md and exactly one
DIR/r3_verify.md. If DIR/r3_verify.md does not exist afterwards, create it with the shell, without retyping
anything, as the concatenation of: the lines "The document below is a draft proof. Check the argument step by
step: for every inequality, interchange, cited result, and 'it follows that', ask whether it actually follows
as written. List every error or gap in order of severity, and say explicitly whether the main claim is
proved.", a blank line, the line "## The draft proof", a blank line, and the file DIR/proof.md.
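
The step builds that fallback file with the shell; this sketch only shows the resulting layout. The name
`write_verify_fallback` is hypothetical.

```python
import os

INSTRUCTION = (
    "The document below is a draft proof. Check the argument step by\n"
    "step: for every inequality, interchange, cited result, and 'it follows that', ask whether it actually follows\n"
    "as written. List every error or gap in order of severity, and say explicitly whether the main claim is\n"
    "proved."
)


def write_verify_fallback(run_dir):
    """Hypothetical helper: create r3_verify.md only if it does not exist yet."""
    target = os.path.join(run_dir, "r3_verify.md")
    if os.path.exists(target):
        return False
    with open(os.path.join(run_dir, "proof.md"), "rb") as src:
        proof = src.read()  # bytes, so the draft is copied unchanged
    header = INSTRUCTION + "\n\n## The draft proof\n\n"
    with open(target, "wb") as dst:
        dst.write(header.encode("utf-8") + proof)
    return True
```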
**(h) Commit wave.** Run every DIR/r3_q{k}.md (there are none in the SHORT tail) plus DIR/r3_verify.md as one
wave (no screen step for this wave).
**(i) Finalize.** One `math-proof-judge` with the FINALIZE BRIEF ({PARTIALS_FIN}: the text given after the FINALIZE BRIEF
when the tail is FULL and R ≥ ESC_ROUND, empty otherwise) → the final DIR/proof.md. Then the stand-alone
check: run `grep -noE 'r[0-9]+_q[0-9]+|round[0-9]+_q[0-9]+|extra_q[0-9]+|r3_verify|[A-Za-z0-9_]+\.answer\.md|[A-Za-z0-9_]*summary\.md|synthesis\.md|ledger\.md|notes\.md|index\.md' DIR/proof.md || true`
(plain file handling; you are not reading the mathematics; no output means proof.md is clean). If it prints anything, proof.md still points at run
files a referee cannot open: launch the finalize judge ONCE more with the FINALIZE BRIEF preceded by the added
first paragraph "DIR/proof.md still refers to run files (grep found: {the matches, at most ten, comma-separated}).
A referee reads proof.md alone and cannot open them. Rewrite DIR/proof.md so that every argument it relies on is
written out in full inside proof.md itself, with no reference to any file in this directory.", note
"standalone-check: resent" in state.md, and accept whatever proof.md that launch leaves (do not repeat the check).
Update state.md ("phase: finished"). Reply to the user with:
- where proof.md is;
- how many rounds ran and why the loop ended (the script's verdict line);
- how many worker queries ran, how many were answered and how many ended partial;
- whether the goal was ever replaced or raised (one line, from state.md; if DIR/result-so-far.md exists, say
  that it holds the earlier result as the worker wrote it, checked only as far as the goal-change line recorded,
  and that proof.md and its Status section supersede it);
- the judge's Status paragraph from its finalize reply, quoted.

Do not restate or assess the mathematics yourself.
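
To see what the stand-alone check of step (i) catches, the same pattern can be tried in Python; the step itself
runs the grep command. The name `run_file_refs` is hypothetical. Python takes the first alternative that
matches where grep takes the longest, so the matched text may be shorter, but the same lines are flagged.

```python
import re

RUN_FILE = re.compile(
    r"r[0-9]+_q[0-9]+|round[0-9]+_q[0-9]+|extra_q[0-9]+|r3_verify"
    r"|[A-Za-z0-9_]+\.answer\.md|[A-Za-z0-9_]*summary\.md"
    r"|synthesis\.md|ledger\.md|notes\.md|index\.md"
)


def run_file_refs(proof_text, limit=10):
    """Hypothetical helper: up to `limit` (line number, match) pairs; empty means clean."""
    found = [
        (number, match.group(0))
        for number, line in enumerate(proof_text.splitlines(), start=1)
        for match in RUN_FILE.finditer(line)
    ]
    return found[:limit]  # the resend paragraph quotes at most ten matches
```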

## Rules that hold throughout
- Every judge step and every worker is a NEW subagent launch (the Agent tool) with `subagent_type` set
  explicitly; never omit it. The sub-agents ship with this plugin and your agent list normally shows them under
  plugin-scoped names: `math-proof:math-proof-judge`, `math-proof:math-proof-worker`,
  `math-proof:math-proof-worker-deep`. Decide the name seat by seat: for each of the three, use the bare name
  (`math-proof-judge`, `math-proof-worker`, `math-proof-worker-deep`) if your agent list offers it, otherwise the
  scoped name. Mixing the two forms is fine (a bare-named copy in the user's or the project's agents directory is
  how a user changes that one seat's settings, and is meant to win). If one of the three is listed under neither
  name, tell the user that the math-proof plugin's sub-agents are not in this session's agent list and that they
  should open `/plugin` to check that math-proof is installed and enabled, restart Claude Code, and give the
  same /math-proof:siege line again; then stop before round 1. Record in state.md the name used for each seat.

  Judge steps use `math-proof-judge`. The workers of round waves and their re-runs use `math-proof-worker` in
  rounds before ESC_ROUND and `math-proof-worker-deep` in round ESC_ROUND and every later round; the workers of
  the proof tail (extra-query waves, the commit wave, r3_verify) use `math-proof-worker-deep` if a wave ran in
  round ESC_ROUND or later (R ≥ ESC_ROUND in state.md) and `math-proof-worker` otherwise. The choice is purely
  by round number, never by your own view of how the attempt is going.

  Never reuse, resume or send a message to an earlier subagent. Do not pass a `model` to the Agent tool: judges
  and workers run on this session's model. Launch a whole wave in ONE message so the workers run in parallel;
  never run a subagent in the background.
- In every brief and worker prompt below, DIR stands for the run directory's absolute path and the other
  {bracketed} slots for the values named; substitute them and send the text otherwise VERBATIM. Do not add
  encouragement, hints, opinions about the problem, deadlines, or summaries of results to any brief or prompt.
- One fixed addition to EVERY `math-proof-judge` launch: after the brief, append a blank line,
  the line "Problem statement (for reference — DIR/problem.md is the authoritative text; go by the file wherever
  this copy differs or looks garbled):" and then the complete contents of DIR/problem.md, byte for byte (you read
  it during setup). It is reference material, there so that the judge's first request already contains the
  problem. It changes no instruction in the brief: the briefs' rule that the judge must not copy the problem
  statement into query files still stands, and DIR/problem.md, which every brief names, remains the
  authoritative text. (Worker prompts carry the same text, in the fixed form given below.) Paste it exactly: copy
  the text you read from DIR/problem.md character for character, never from memory and never retyped.
- You never write or edit query files, answer files (finished or partial), summaries, ledger files, notes.md or
  proof.md yourself. The only files you write are state.md, index.md, the problem copy, the fallback r3_verify.md
  and result-so-far.md (both by copying or concatenation only); beyond that you only copy or move files where a
  step says so (cp/mv: summary.md, and the r3_verify.first renames in the proof tail). You do not read answer files beyond confirming they exist (`test -s`);
  which of them are finished is decided by the bookkeeping script (`SCRIPT answers`, below), never by you.
- Worker prompts are always exactly this, with {Q} the query file stem (for example round2_q3, extra_q1,
  r3_q2, r3_verify), {PROBLEM} the complete contents of DIR/problem.md, byte for byte, and {EARLIER} an empty
  line (except when launching a query that this wave's latest `answers` run reported "partial": then {EARLIER}
  is the paragraph given after this prompt, with an empty line before it and after it):
  "Task file: DIR/{Q}.md — read it first; the task concerns the problem stated below (DIR/problem.md holds the
  authoritative text of the problem; read it if anything in the copy below looks garbled). Write your answer to
  DIR/{Q}.answer.md as you go, and when you have finished, whatever the outcome, make the file's last line this
  end line, exactly:
  === END OF ANSWER {Q} ===
  {EARLIER}
  Problem statement (verbatim, for reference):
  {PROBLEM}"
  {EARLIER}, when not empty, is exactly: "An earlier worker's attempt at this task was cut off part-way; its
  unfinished answer is DIR/{Q}.partial.md — read it after the task file, use whatever in it you can check
  yourself, trust none of it as established, and write your own complete answer to DIR/{Q}.answer.md, ending
  with the end line above."
  The end line is how a finished answer is told from one a worker was cut off in the middle of (by a usage
  limit, an error or its turn limit); the bookkeeping script checks for it, you never do.
- Running a wave of query files means these steps, in order:
  1. Launch one worker of the type this wave uses (`math-proof-worker` or `math-proof-worker-deep`, see the
     first rule) per file, all in one message.
  2. When all have returned (never earlier: a worker still running is still writing its file), run
     `SCRIPT answers DIR {Q1} {Q2} …` with the stems of the wave's query files, as a command on its own, and
     read what it prints before you write any index line or launch anything. It decides, without your reading
     anything, which answer files are finished, and prints one line per query: "{Q}: answered"
     (DIR/{Q}.answer.md ends with that query's end line: its worker finished it), "{Q}: partial" (a worker wrote
     something but never finished; the script has moved that unfinished file to DIR/{Q}.partial.md, so that a
     .answer.md file always means a finished answer) or "{Q}: no answer". It then prints a line
     "TOTAL (n queries): …" with the three counts. If it prints an ERROR line instead, it is safe to correct the
     command (DIR first, then stems such as round2_q1) and run it again.
  3. Append to DIR/index.md ONE line per query: "{Q} | answered | ", "{Q} | partial | " or "{Q} | no answer | "
     as the script said, followed by the first 300 characters of the worker's reply to you (its abstract, not
     the answer file's contents), with newlines replaced by spaces so the entry stays on a single line.
  4. If, and only if, some query of the wave is not answered, relaunch a fresh worker for each such query (once,
     all in one message; launch nothing for answered queries; a partial query's prompt carries the {EARLIER}
     paragraph, which hands the new worker the unfinished file). When they have all returned, run
     `SCRIPT answers` again with ALL the wave's stems (answered queries are unaffected), and append to the
     existing index line of each re-run query (with the Edit tool; no second line for the query)
     " | re-run: answered | ", " | re-run: partial | " or " | re-run: no answer | " as it now reports, followed
     by the first 300 characters of the new worker's reply as before. A query cut off twice stays partial; the
     script keeps the longer of its two unfinished files as DIR/{Q}.partial.md and the other beside it as
     DIR/{Q}.partial.prev.md.

  So an index line reads "{Q} | status | abstract", sometimes followed by " | re-run: status | abstract", and
  the re-run's status, when there is one, is the one in force; the plan, draft, refine and finalize briefs tell
  the judges what a partial file is. Never launch a worker for a query between a worker's return and the
  `answers` run that accounts for it. Note the TOTAL line of the last `answers` run for the wave (the one over
  all its stems, so its count n equals the wave's size): the FLOOR rule below and state.md use it.
- No user will answer you during this session: never end your turn to ask how to proceed, never wait for
  confirmation, and never stop early because something went wrong. Decide by these rules and keep going until
  the protocol is finished or a rule below says to stop. A subagent that returns an error, an interrupted result
  or an empty reply is recorded in index.md / state.md and the protocol carries on; one lost worker is normal. A
  judge step that comes back errored or interrupted is relaunched once immediately. If the same judge step fails
  (errors out, or writes none of its files) twice in a row, stop and report where things stand.

  If, once a round's wave has ended after its one re-run, answered + partial on that last TOTAL line is smaller
  than the FLOOR number the script printed with its WAVE verdict (screening verdicts do not count against this),
  stop and report: something systematic is wrong and continuing would only spend judge steps on nothing. Tell
  the user that the likeliest cause is a usage limit or an outage that cut the workers off, that the run's files
  are intact, and that giving the same /math-proof:siege line again in this directory resumes the run once the
  cause has cleared. (If that TOTAL line's n is smaller than the wave, you ran `answers` on only some stems; run
  it on all of them first.) The extra-query and commit waves have no floor.
- Extra queries: when a draft or refine brief allows it, the judge may write up to 3 files named
  DIR/extra_q{k}.md using the next unused numbers k; the whole run has a budget of 10 (once DIR/extra_q10.md
  exists, no more may be written — the briefs say so). When a judge's reply says it wrote extra query files,
  confirm they exist, run them as a wave (their answers land in DIR/extra_q{k}.answer.md, or in
  DIR/extra_q{k}.partial.md for one cut off twice — the index says which), then relaunch that same step ONCE
  with this added first paragraph: "Your extra queries have been answered: read DIR/extra_q*.answer.md (the
  index says which exist). Finish the step now; do not write further extra queries in this step." A second
  batch of extra files from the relaunched step is left on disk unanswered.
- Rewrite DIR/state.md after every step: protocol, settings, current phase, attempt counters, and a growing
  one-line-per-step log; each round's plan line also records the wave cap passed to the check command and each
  wave's line the worker type launched and the last TOTAL line (e.g. "cap 10, math-proof-worker-deep ×9, answered 8,
  partial 1, no answer 0"). It is your only memory if this conversation is ever compacted; if you find yourself
  unsure where you are, read state.md and ${CLAUDE_SKILL_DIR}/SKILL.md again.
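
The floor test and the extra-query budget can be sketched as two small functions. This is an illustration of
the rules, not code from scripts/ledger.py: the function names and return values are hypothetical, the counts
are assumed to have been read off the TOTAL line already, and extra query files are assumed to be numbered
consecutively from 1.

```python
import re

EXTRA_PER_STEP = 3  # a draft or refine step may write at most 3 extra queries
EXTRA_BUDGET = 10   # the whole run may write at most 10


def wave_action(n, wave_size, answered, partial, floor):
    """Hypothetical helper: what to do after a round's wave and its one re-run."""
    if n < wave_size:
        return "recount"  # `answers` covered only some stems; run it on all first
    if answered + partial < floor:
        return "stop"     # systematic failure: report to the user
    return "continue"


def next_extra_numbers(file_names):
    """Hypothetical helper: the numbers k still open for DIR/extra_q{k}.md.

    Assumption: existing extra query files are numbered consecutively from 1.
    """
    pattern = re.compile(r"extra_q(\d+)\.md")  # skips .answer.md and .partial.md
    used = [int(m.group(1)) for m in map(pattern.fullmatch, file_names) if m]
    start = max(used, default=0) + 1
    return list(range(start, min(start + EXTRA_PER_STEP, EXTRA_BUDGET + 1)))
```

The recount test comes first because an incomplete TOTAL line undercounts and could trip the floor by mistake.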

## PLAN BRIEF (round {r} of at most {MAX_ROUNDS}; {CAP}, {HORIZON}, {CONCLUDE_RULE}, {ESC_SUMMARY} and {ESC_WAVE} depend on r, see (a) and below)
> Step: plan round {r} of at most {MAX_ROUNDS}.{HORIZON} Files: the problem is DIR/problem.md; your running notes are
> DIR/notes.md; the running summary from the previous round is DIR/summary.md (absent in round 1); the claims
> ledger is DIR/ledger.md (absent or empty until something is recorded); the previous round's results are the
> files DIR/round{r-1}_q*.answer.md whose line in DIR/index.md gives the status "answered" (each line reads
> "query | status | abstract", sometimes followed by "| re-run: status | abstract", and then the re-run's
> status is the one that holds; none in round 1), plus DIR/extra_q*.answer.md if any exist. A query whose
> status is "partial" has instead a file DIR/round{r-1}_q{k}.partial.md: the notes of an engine that was cut
> off part-way. Read it too, for leads and for material to build new queries on, but nothing in it is
> established — it can prompt an OPEN line or a query, never by itself a PROVED line (one exception: if it
> holds a complete written proof or refutation of the [GOAL] claim, or of an earlier goal, since raised, that
> the audit rule below still covers, that proof counts as "in hand" for the audit rule exactly as if the file were
> finished — you also write the settled [GOAL] line that the audit and conclusion rules call for, with that
> query's stem (e.g. round3_q2) as its locator — and the verify queries then decide).
> (Every finished result file ends with a bookkeeping line "=== END OF ANSWER … ===": it is not part of the
> mathematics; leave it out of anything you splice or quote.) Read the problem, your notes, the summary, the
> ledger and the index first, then the previous round's result files — each file once, in full.
>
> 0. Screen first (rounds 2 and later). As you read the previous round's result files, check that each is a
> genuine attempt at its query — not a refusal, an empty or near-empty file, off-topic text, or work on a
> different problem. Write DIR/judge/screen_r{r-1}.md with one line per query of that round, exactly
> "round{r-1}_q{k}: OK" or "round{r-1}_q{k}: DEGENERATE: one-line reason" ("DEGENERATE: no answer" for a query
> whose status is no answer; a partial query's .partial.md is screened by the same test as a finished file —
> being unfinished is not itself degenerate), and ignore every file you marked DEGENERATE in everything below.
> This is screening, not grading: a wrong, weak or incomplete answer is still OK.
>
> You are directing a structured multi-round attempt at a hard mathematics problem. Each round, you compose
> queries that are sent independently to a deep reasoning engine with a very large thinking budget; the
> results come back as files, and you fold what they established into a running summary before composing the
> next round. This is round {r} of at most {MAX_ROUNDS}.{HORIZON} {CONCLUDE_RULE}
>
> Do these three things, in order.
>
> 1. Update the running summary. Rewrite it from scratch into DIR/round{r}_summary.md: it REPLACES the
> previous summary and is the only memory later rounds (and the final proof assembly) have of what came
> before, so carry forward everything still relevant. Record: what has been established, citing the result
> file that showed it (e.g. round2_q3); promising partial progress; dead ends, and why each is dead; and the
> open gaps that stand between the current state and the goal. Be honest — an overclaimed summary poisons
> every later round. Keep it under 6000 words. Then decide where to target next: end the summary with a
> section naming where the next round should concentrate — sharpening the strongest partial result, closing
> the most load-bearing open gap, verifying something the attempt now depends on, or abandoning a dead line for
> a fresh lens. Early rounds usually explore (varied independent reformulations and approaches); later rounds
> usually exploit (focused attempts, verification of key steps). The choice is yours each round.{ESC_SUMMARY}
>
> 2. Update the claims ledger. Alongside the summary, the run keeps a numbered ledger of claims, each marked
> PROVED, REFUTED, or OPEN. Unlike the summary, the ledger is never rewritten: the lines you write now are
> APPENDED verbatim (the numbering is added for you), and an existing entry is removed from force only by
> appending an explicit RETRACT line naming its number. Write DIR/round{r}_ledger_block.md containing ONLY this
> round's new lines, one per line, each of the form "PROVED: one-sentence claim — locator", "REFUTED:
> one-sentence claim — locator", "OPEN: one-sentence claim — locator" (locator = the result file stem, e.g.
> round2_q3), or "RETRACT 4: one-sentence reason entry 4 no longer stands". Append a line for every
> load-bearing claim this round settled or opened, a new line for any claim whose status changed (the newest
> line for a claim supersedes older ones), and a RETRACT line for anything now known wrong. Keep lines to one
> sentence: the full ledger is carried verbatim into every later round and into the final proof assembly — it
> is the one memory of this attempt that cannot fold away. Tag the line that states the headline goal with
> [GOAL] right after the status word ("PROVED: [GOAL] …", "OPEN: [GOAL] …"), and tag with [AUDIT] a PROVED
> line recording that a separate verify query checked a complete written proof chain (name that query's
> locator and cite the entry it certifies as "entry N" or "#N"). Tag lines as they arise. In round 1 write
> exactly one [GOAL] line. If the problem fixes the claim to be settled, that claim — the whole claim as posed,
> all parts — is the goal; if the task is
> open-ended (improve, extend or strengthen a given work; find a significant result about something), choose
> the goal now — one precise statement, the most significant result you judge this attempt can establish — and
> record it as the [GOAL] line, OPEN until settled. (i) Status lines. Write a further [GOAL] line for the same
> claim only when its status changes (OPEN → PROVED or REFUTED, or back to OPEN when a verify query finds a
> gap — then also RETRACT the PROVED line) — and then in the very round whose result files first contain the
> complete written proof, so that the verify queries you compose in the same step certify a line that is
> already numbered when their answers return — or to come back to it under (iv) below; never merely to re-word
> it, since only the newest [GOAL] line counts, and an [AUDIT] line must cite by number the [GOAL] entry it
> certifies, which is the newest one when the goal has not moved since (lines in your block are numbered on from
> the last entry of DIR/ledger.md, in file order). (ii) Changing the goal. The goal is not fixed: at any later plan step you may set a new goal by writing a new OPEN [GOAL] line, which is the
> goal from then on (this is no reason to aim low in round 1: choose the round-1 goal exactly as above);
> throughout this brief, "the [GOAL] line" and "the [GOAL] claim" mean the newest [GOAL] line in force and its
> claim. There are two reasons to set a new goal. Replace the goal (RETRACT the old [GOAL] line — if it was
> PROVED and the proof stands, re-enter what it proved as an ordinary untagged PROVED line — then write the new
> one) if it turned out false, ill-posed or already known, and also if you find it is narrower than, or
> different from, the claim the problem itself poses — then the posed claim is the new goal (a replacement, not
> a raise, even when the narrower goal was already PROVED: on a problem that fixes its claim the run's verdict is
> about that claim); for a goal you chose yourself in round 1 on an open-ended task, a refutation means replace it and continue (for a goal you raised to, see (iii)), and a
> REFUTED [GOAL] line ends the run only when the problem itself posed that claim. Or raise the goal: once the
> current goal is PROVED, if a more significant result now looks within reach of the rounds that remain — a
> stronger statement, or the general case of what was proved — write the new statement as an OPEN [GOAL] line
> (locator roundN_plan, N being this round's number), held to the same standard as the round-1 choice (one
> precise statement that you judge this attempt can establish, not one that as far as you can tell is false,
> ill-posed or already known). A raise is always an OPEN line: never write as a PROVED [GOAL] line a claim
> stronger than what the result files actually prove. When the problem itself posed the claim and it is proved
> as posed, there is nothing to raise to: conclude.
> (iii) What a raise leaves in place. When you raise, do not retract the proved goal or its
> [AUDIT] lines: they stay in force as ordinary entries, and that result is what the final document presents if
> the raised goal is not reached. If instead a verify query finds a gap in the proof of the goal you raised away
> from, RETRACT its PROVED [GOAL] line — never leave in force a PROVED [GOAL] line whose proof has failed its
> check — and decide afresh under (ii) which statement is the goal (to return to the earlier one, write it as the
> newest OPEN [GOAL] line and aim the wave at the gap). A REFUTED raised goal is not the run's verdict, and its
> refutation needs no verify queries (the audit rule below is for a goal the run may conclude on): record it as a
> "REFUTED: [GOAL] …" line naming the refuting file, then re-state the goal you proved below it, as (iv)
> describes, and conclude on that. Raising is a judgment, not a duty: if nothing clearly more significant looks
> within reach, conclude on the proved goal under the rule on concluding given earlier in this brief; and if the
> first two waves aimed at a raised goal (the raising round's own wave is the first) leave it no nearer — no
> proof of it, and no new route to one — then at the next plan step come back to the goal already proved and
> conclude. Coming back takes precedence over the summary's chain and progress rules and the escalation rule
> below, which direct a wave at a stalled statement only while it stays the goal: a step that comes back
> composes no queries other than any verify queries the audit rule still requires for the goal it returns to (one audit wave, then
> conclude). Other than coming back to a goal already proved, do not swap a goal for a weaker one because it is
> proving hard: what was established toward an unreached goal is presented by the proof-writing steps as it
> stands. Stronger or further results that you do not adopt as the goal stay as ordinary PROVED/OPEN lines and
> belong in the proof's "Other routes" section.
> (iv) Coming back. To come back to
> a goal proved earlier (the raised statement did not yield), re-state it in this round's block as a "PROVED:
> [GOAL] …" line citing its earlier entry as "entry N" or "#N", placed after any other [GOAL] line the block
> holds so that it is the newest (lines are numbered in file order), and below it re-state its certifications as
> [AUDIT] lines, each naming its verify query's locator as before and citing the new line's number in the same
> form (count it: if DIR/ledger.md ends at entry 23 and the re-stated goal is the second line of your block, it
> is entry 25) — one such line suffices when the re-stated goal line cites the earlier entry, otherwise two, from
> separate queries; then conclude under the rule on concluding. Leave the file empty if no claim was settled,
> opened, changed, or retracted.
>
> 3. Compose the next round's queries — or conclude. If and only if the material in hand fully establishes
> the goal, write DIR/round{r}_DONE.md containing one line naming where the material establishes it, and write
> no queries (if you raise the goal in this step, compose a wave for it instead — never write
> DIR/round{r}_DONE.md in the same step as a raise). Otherwise write between 1 and {CAP} query files DIR/round{r}_q1.md, DIR/round{r}_q2.md, …
> (consecutive numbers) aimed at the target you chose. While the [GOAL] line is OPEN, parallel queries are
> cheap and independent, so prefer using most of the budget; make them genuinely different attempts at the
> target, not rewordings of one attempt. Once a complete written proof (or refutation) of the [GOAL] claim is in
> hand, the wave shrinks: compose the verify queries the audit rule below requires plus at most 2 others, aimed
> at what the final proof document will need (a corollary's full write-up, the proof of a lemma that was only
> cited, an independent second proof). If instead you raise the goal in this step (item 2), the wave does not
> shrink: the verify queries for the proved chain still go out — when their certifications return in a later
> round, record them as [AUDIT] lines naming their locators and citing by number the PROVED entry of the goal
> they certify, even though the goal has since moved on — and the rest of the wave, up to the cap, is composed
> for the new OPEN [GOAL] line. When this brief carries the escalation rule below, that part of the wave follows
> it, with the raised statement as the [GOAL] claim of which no proof is in hand: first go back and give the
> summary its 'The chain and the missing statement' section for the raised statement (summary rule (iii); if
> nothing yet reduces it, the raised statement itself is the missing statement, and its OPEN [GOAL] line serves
> as its ledger entry), then compose that part of the wave under the escalation rule. Each query must be
> self-contained: the reasoning engine sees ONLY that query file followed by the complete problem statement — no
> summary, no ledger, no other results, no other round — so include, inline, any prior result or partial
> argument the query builds on (splice long passages in from the answer file with the shell rather than
> retyping them). Do NOT copy the problem statement itself into any query.
> Targeting rule (applies every round). Of the queries you compose, at least half (rounded up) must ATTEMPT
> open questions this run has itself flagged: the open questions named in result files, the OPEN claims in
> the ledger, and the open gaps in your summary. Mark each such query by making its FIRST line exactly
> "kind: attempt", and name inside it the specific open question it attempts. An attempt query tries to SETTLE
> its question — prove it, refute it, or reduce it to something strictly easier — not to survey it, re-derive
> known ground around it, or polish the document. A verdict that a question is "established: open" (or that
> the goal is beyond the state of the art) is NOT final and must not be inherited by later rounds as settled:
> reopen it and aim attempt queries directly at it.
> Audit rule (applies every round). Whenever a result file in hand gives a complete written proof (or
> refutation) of the [GOAL] claim — or of a goal you raised away from, in this step or earlier (not the
> refutation of a goal you raised to: item 2 (iii)) — that fewer
> than two verify queries have yet certified, at least as many of this round's queries as are still missing (two, or one)
> must be independent verify queries of that written chain — if several result files each give a complete proof,
> pick the most complete one and send both verify queries against that same chain. Each carries the complete argument verbatim —
> assemble the query file with the shell from the answer file (cat, sed; from the partial file, under the
> exception given with the file list above), do not retype or paraphrase it — and
> asks for a step-by-step check of every inference, ending in an explicit verdict on whether the chain proves
> the claim exactly as stated; they count as attempt queries (first line "kind: attempt", naming the [GOAL]
> entry they audit); two certifications satisfy the gate — add a third only if it checks something the two do
> not. When such a certification comes back positive, record it as a PROVED [AUDIT] line naming its locator and
> citing, by number, the [GOAL] entry it certifies (that goal's settled line, even if the goal has since been
> raised); when the ledger then qualifies (see above), conclude.{ESC_WAVE}
> Retrieval rule. The running summary is a compression and can drop or invert what a result actually said.
> Whenever you rely on or contradict a prior result — in the summary rewrite, in a ledger line, in your target
> choice, or in a decision to conclude — first read that result's answer file and work from what it actually
> says, not from the summary's paraphrase of it.
>
> Finally rewrite DIR/notes.md, and reply in under 150 words: concluded or not, how many query files and how
> many of them are attempt queries, and the target in one sentence. If you replaced, raised or came back to a
> goal this round (item 2), add one more sentence, not counted in the 150 words, beginning "Goal change:" —
> which of the three, what the goal was and what it is now (each in a short phrase), and the result already
> proved if one stands, with its ledger entry number and how many verify queries have certified it so far; for a
> raise, also name by full path the answer file or files that hold that result's complete proof (form: "Goal
> change: raised — entry N, proved in DIR/roundK_qJ.answer.md (certified by M verify queries so far), is …; the
> goal is now …").
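
The bookkeeping the plan brief asks for (index status, ledger numbering, the newest goal in force, the attempt
and audit quotas) can be sketched as follows; the sketch is not part of the brief text. All function names are
hypothetical and none of this is taken from scripts/ledger.py. It assumes every non-blank block line, RETRACT
lines included, receives a number.

```python
import re

GOAL = re.compile(r"(PROVED|REFUTED|OPEN): \[GOAL\]")
RETRACT = re.compile(r"RETRACT (\d+):")


def effective_status(index_line):
    """Status of one index line; a re-run's status overrides the first one."""
    fields = [f.strip() for f in index_line.split("|")]
    reruns = [f[len("re-run:"):].strip() for f in fields if f.startswith("re-run:")]
    return reruns[-1] if reruns else fields[1]


def append_block(ledger, block):
    """Number a round's block on from the last (number, line) entry, in file order.

    Assumption: RETRACT lines are numbered like any other line.
    """
    start = ledger[-1][0] + 1 if ledger else 1
    lines = [line for line in block.splitlines() if line.strip()]
    return ledger + list(enumerate(lines, start))


def newest_goal(ledger):
    """The newest [GOAL] entry that no RETRACT line names, or None."""
    retracted = {int(m.group(1)) for _, line in ledger if (m := RETRACT.match(line))}
    goals = [(n, line) for n, line in ledger if n not in retracted and GOAL.match(line)]
    return goals[-1] if goals else None


def min_attempt_queries(n_queries):
    """Targeting rule: at least half of the queries, rounded up."""
    return (n_queries + 1) // 2


def verify_queries_missing(certifications):
    """Audit rule: two certifications satisfy the gate."""
    return max(0, 2 - certifications)
```

With the brief's own example, a ledger ending at entry 23 gives the second line of the next block the number 25.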

{CONCLUDE_RULE} is, when r < MIN_ROUNDS, exactly: "You may conclude in this round, before round {MIN_ROUNDS},
as soon as the claims ledger holds the headline goal settled — a PROVED or REFUTED line tagged [GOAL] ("PROVED:
[GOAL] …") — and at least two PROVED lines tagged [AUDIT]. Each [AUDIT] line is the certification returned by a
separate verify query that checked the complete written proof chain (not a sketch or outline); it must name
that query's locator (e.g. round3_q2) and cite the [GOAL] line, or a line it cites, by ledger id written "entry
12" or "#12" — at least one [AUDIT] line citing the [GOAL] line itself. When the ledger qualifies, decide in
this step between two things: conclude, or raise the goal (item 2 below says when and how) and compose a wave
for the raised goal. Do not run further waves merely to reach round {MIN_ROUNDS} or to polish — the
proof-writing steps that follow do the polishing. Tag lines as they arise. If the ledger does not yet qualify,
compose a wave (the audit rule below says when it must contain verify queries)."
— and when r ≥ MIN_ROUNDS it is exactly: "From this round on you may conclude whenever the material in hand
fully establishes the [GOAL] claim — except that if a complete written proof is in hand that fewer than two verify queries
have yet certified, the audit rule below still applies this round (one audit wave, then conclude) — and when such a proof is in hand,
this round's ledger block must already carry the [GOAL] line settled, written in the ledger's ordinary form
"PROVED: [GOAL] …" (or "REFUTED: [GOAL] …") with nothing between the status word and the tag — that it is not
yet certified needs no mark of its own, the [AUDIT] lines record certification —, in the same step that composes
its verify queries. Once the [GOAL] claim is established you either conclude (after its audit wave, where the
audit rule applies) or raise the goal (item 2 below; a raise need not wait for the audits), never both in one
step: a step that raises the goal writes no DONE file, since a raised goal is settled by a wave, not by concluding. If you raised the goal in an earlier round and
the raised statement has not yielded, you may conclude on the goal already proved, re-stating it as the newest
[GOAL] line as item 2 (iv) describes. In the final round, do that rather than letting the rounds simply run out."
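
The ledger test for concluding before MIN_ROUNDS can be sketched as below; it is one reading of the rule, not
part of the substituted text and not the check in scripts/ledger.py. The function names are hypothetical. The
input is assumed to map entry numbers to the lines still in force, and an [AUDIT] line's locator is assumed to
be its last roundN_qK token.

```python
import re

GOAL = re.compile(r"(PROVED|REFUTED|OPEN): \[GOAL\]")
CITE = re.compile(r"(?:entry\s+|#)(\d+)")  # "entry 12" or "#12"
LOCATOR = re.compile(r"round\d+_q\d+")


def cited(line):
    """Ledger ids a line cites."""
    return {int(n) for n in CITE.findall(line)}


def may_conclude_early(in_force):
    """Hypothetical helper. in_force: {entry number: line}, retracted entries removed."""
    goals = [n for n in sorted(in_force) if GOAL.match(in_force[n])]
    if not goals or in_force[goals[-1]].startswith("OPEN"):
        return False  # the newest goal is not settled
    goal = goals[-1]
    accepted = {goal} | cited(in_force[goal])  # the goal line, or a line it cites
    locators, cites_goal_itself = set(), False
    for line in in_force.values():
        if not (line.startswith("PROVED:") and "[AUDIT]" in line):
            continue
        found = LOCATOR.findall(line)
        if found and cited(line) & accepted:
            locators.add(found[-1])  # assumption: the last token is the locator
            cites_goal_itself = cites_goal_itself or goal in cited(line)
    return len(locators) >= 2 and cites_goal_itself
```

Counting distinct locators enforces "separate verify queries". It also shows why one re-stated [AUDIT] line is
enough under item 2 (iv): the two old audits still count through the earlier entry the re-stated goal cites, and
the new line supplies the direct citation.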

{HORIZON} is empty when r ≤ MAX_ROUNDS−2; when r = MAX_ROUNDS−1 it is exactly: " So at most one further round
can run after this one." and when r = MAX_ROUNDS exactly: " So this is the final round: whatever its queries
return goes straight to the proof-writing steps, with no further round to act on it." (Note the leading space.
{MAX_ROUNDS} in the brief is the MAX_ROUNDS setting written as a number, every round.)
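
A minimal sketch of the {HORIZON} substitution, showing why the leading space matters: the placeholder follows
a full stop directly. The two strings are the ones given above; the function names are hypothetical.

```python
def horizon(r, max_rounds):
    """Hypothetical helper: the text substituted for {HORIZON} in round r."""
    if r == max_rounds:
        return (" So this is the final round: whatever its queries return goes straight to the"
                " proof-writing steps, with no further round to act on it.")
    if r == max_rounds - 1:
        return " So at most one further round can run after this one."
    return ""  # r <= max_rounds - 2


def step_line(r, max_rounds):
    """Hypothetical helper: the opening sentence(s) of the plan brief."""
    # No space is added before the horizon text; it carries its own leading space.
    return f"Step: plan round {r} of at most {max_rounds}.{horizon(r, max_rounds)}"
```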

{ESC_SUMMARY} is empty when r < ESC_ROUND; when r ≥ ESC_ROUND it is exactly (leading space included):
" From this round on four further rules govern the summary; because rule (iii) asks you for mathematics of your
own, write the summary file with its carried-forward material and (i)–(ii) before working (iii) out, then extend
it — a message spent only thinking can be cut off and what was not written is lost. (i) Standing results: keep a
section of that name listing every PROVED ledger line that is a theorem about the problem in general (all parameters), an exact
reformulation or reduction of the [GOAL] claim to a named simpler or classical statement, or a complete
solution of a natural special case — each with its locator — even when it cannot by itself finish the goal;
never drop an entry from this section (mark it 'not on the current line' instead), because if the goal is not
reached the final document is built around these. (ii) Dead ends: a route is dead only by a precise statement
that was REFUTED and the result file that refuted it, and is recorded in exactly that form. One result file
reporting an obstruction, a failed search inside one ansatz or one candidate, or that a route reaches only part
of the goal, closes that candidate, not the route: list such routes under the open gaps as 'set aside, not
refuted', open to re-attack. (iii) The chain and the missing statement. First decide whether a complete written
proof or refutation of the [GOAL] claim is in hand. A result file that proves last round's missing statement
exactly as stated, when that chain needs nothing further, IS one: in that case record the [GOAL] line PROVED (or
REFUTED, for a disproof) in this round's ledger block, citing by number the entries the chain uses and naming the
new proof's locator, and compose the audit rule's verify queries so that they carry the WHOLE chain — the cited
entries' arguments and the new proof, each spliced from its answer file, joined by the chain's derivation exactly
as last round's summary states it. If a complete written proof or refutation is in hand, that way or any other,
skip the rest of (iii) and all of (iv). Otherwise the summary carries a section headed exactly 'The chain and the
missing statement', rewritten every round, with four labeled parts. Chain: the derivation by which the [GOAL]
claim (or its negation, when the line pursued is a disproof — then read 'proof of the missing statement' below
accordingly) follows from results already PROVED — cited by ledger
number, statements only — together with exactly ONE further statement not yet proved; write the derivation out
step by step, so that a reader holding the cited entries and a proof of that one statement would hold a complete
proof. If the material does not yet reduce the goal to a single statement, take as the missing statement the
strongest intermediate claim the main line needs next, and say in the chain what would still remain after it.
Missing statement: that one statement written out in full and self-contained — every quantifier, every object
defined, and every hypothesis of the problem it may use stated with it (a statement stripped of a hypothesis it
actually needs becomes false, and its refutation then discredits a sound line). It may carry hypotheses of its
own — a restriction to some of the objects or to part of the parameter range — only if the chain shows, citing
PROVED entries, that everything outside those hypotheses is already settled; a statement whose proof would still
leave some of the objects the problem admits unsettled is a special case, not the missing statement. Among
statements that would complete the chain prefer the simplest and most concrete. Enter it in the ledger as an
OPEN line (as locator write roundN_plan, N being this round's number) the first time you state it and whenever
its wording changes — and then also RETRACT the OPEN line of the wording it replaces — so that later rounds and
queries can refer to it. Why it should hold: your own sketch, in at most fifteen lines, of why you believe it and
by what kind of argument it could be proved — do this mathematics yourself: if you can see a candidate mechanism,
of whatever kind, that would give it, state it precisely; a conjecture of yours that the engines then prove or
refute is among the most useful things this step produces. Tried so far: one line per query already spent on
this statement or an earlier wording of it — locator, the approach it took, and what it yielded (a proof of a
special case, an equivalent reformulation, an obstruction, nothing); identical copies of one task share a line;
an approach so listed counts as tried. (iv) Progress test. Open the target section by saying whether the last two
rounds produced progress on the chain, counting as progress ONLY: a proof of the missing statement; a proof of the
[GOAL] claim; a new PROVED result that holds for every object the hypotheses admit and shortens the chain; or the
replacement of the missing statement by a strictly simpler one (simpler, not merely narrower), with the chain
re-derived. Settling a further part of the objects while the hard part of the missing statement stays open — so
that the statement merely narrows — or an equivalent reformulation of it, is recorded under (i) but is not
progress in this sense. If there was none, write 'main line stalled — no universal progress', say in one line
what in your sketch or decomposition differs from last round's, and do not respond by opening another special
case or by turning to other routes for breadth: the wave (unless item 2 (iii) now has you come back to a goal
already proved and conclude) goes to the missing statement itself under the Closing rule below, and what must change is your own sketch in (iii) — a different mechanism for the same statement, or
a different decomposition of the chain with a different missing statement. If a result file REFUTED the missing
statement exactly as stated, do not rescue it merely by excluding the counterexample's class (unless a PROVED
entry already settles that class, and the chain says so): either state a corrected missing statement and
re-derive the chain for it in full, or record the line as dead under (ii) and build the chain of the next most
promising line. From this round on, 'verifying' as a target means only the audit rule's goal audits and the one
chain check the Closing rule's item (c) allows."
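
The shape rule (iii) asks for can be written schematically; this is not part of the substituted text, and the
symbols are introduced here only for illustration. Let $G$ be the [GOAL] claim (or its negation, for a
disproof), $P_1, \dots, P_k$ the cited PROVED entries, and $M$ the missing statement. The chain is a written
derivation of

$$
P_1 \wedge \dots \wedge P_k \wedge M \;\Longrightarrow\; G .
$$

In the simple case, assumed here, where $G$ asserts a property $\varphi$ of every admitted object $x \in X$ and
$M$ asserts it only on a subset $H \subseteq X$, the restriction is allowed only when the cited entries already
cover the rest:

$$
G \equiv \forall x \in X\ \varphi(x), \qquad
M \equiv \forall x \in H\ \varphi(x), \qquad
P_1 \wedge \dots \wedge P_k \;\Longrightarrow\; \forall x \in X \setminus H\ \varphi(x) .
$$

Without the last implication $M$ is a special case. Shrinking $H$ while its hard part stays open is the
narrowing that rule (iv) declines to count as progress.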

{ESC_WAVE} is empty when r < ESC_ROUND; when r ≥ ESC_ROUND it is exactly (leading space included; {CAP} substituted
as elsewhere):
" Escalation rule (this round and every later one, for as long as no complete written proof or refutation of
the [GOAL] claim is in hand — once one is, including the case summary rule (iii) describes of a proved missing
statement that completes the chain, the audit rule and the shrunken wave above take over, and (a)–(c) below are
then ignored). The engines answering this round have a much larger thinking budget than those of the opening
rounds, and the wave may hold up to {CAP} queries: use most of it, and spend it on the missing statement of your
chain, stated in full — not on surveys, and not on breadth for its own sake. (a) Every query attacks: it attempts
the missing statement, the [GOAL] claim itself, or a question whose answer would settle or strictly reduce one of
them (settling it for part of the objects only is not a reduction). Do not spend queries on writing up,
polishing, re-deriving or verifying results that do not complete the [GOAL] chain — the proof-writing steps
after the rounds do that, with their own query budget — so the only verify queries in a round are the audit
rule's (the verify queries certifying a goal that was proved and then raised count as the audit rule's) and
the one chain check item (c) allows. Do not spend a query asking an engine to recall or reconstruct a
proof from the literature, of the [GOAL] claim or of anything else: the engines have no library to consult, and
such a task gives them nothing to reason with (invoking known theorems inside an attack is another matter, and
fine). (Only in the final two rounds — this brief's opening 'Step: plan round …' line will then say so
explicitly, in the words "one further round" or "the final round"; if it carries neither, this is not one of
them — up to two queries may instead verify, or write up in full, the standing results the final document will
present.) (b) Closing rule.
Write ONE task file that asks for a complete proof of exactly the missing statement of your chain — or else an
explicit counterexample to it — and that contains: the statement, verbatim as the summary states it; every prior
result it may rest on, spliced in full with its proof from the answer files (cat, sed — never paraphrased); the
chain's derivation of the [GOAL] from it, so that the engine sees what the statement is for and can say so if
that derivation is itself flawed; your sketch of why it should hold, offered as a suggestion the engine is free
to discard; and the explicit sentence that a proof of the statement for only some of the cases it covers — a
sub-class of its objects or a sub-range of its parameters — does not answer the question, though it should be
reported if it is all that was found. Save it as this round's query file q1 (the first of the files named above)
and copy it byte for byte (cp) to q2 and q3: three engines attempt the same statement independently —
independent attempts at one well-posed statement are worth more here than one attempt each at three statements.
These identical copies are intended (the instruction above against rewordings of one attempt does not apply to
them), and all three are attempt queries (first line 'kind: attempt', naming the missing statement as the open
question they attempt). (c) The remaining queries — use most of the cap — also go to the missing statement, each
self-contained (carrying the same splices unless said otherwise below), and each is either a further
byte-for-byte copy of the closing task (allowed: it is one more independent attempt) or genuinely different from
it: an attack by a named approach that does not appear under 'Tried so far' (name it in the task; the engine may
depart from it if it says why); or a listed approach continued from the partial result it returned, with that
result spliced in; or the hardest single step of your own sketch, cut out and posed as a self-contained claim; or
the one obstruction a result file raised against the statement, posed as the thing to overcome or to sharpen into
a counterexample. In the first round a missing statement is posed, and again whenever its wording has changed,
one of these queries instead tries to REFUTE it exactly as stated — by an explicit construction, or by deriving
from it something known to be false. When the same missing statement has already been attacked in two earlier
rounds, one of these queries is given only the statement and the cited entries' statements (no proofs, no
sketch), and is asked first to derive for itself that the statement would complete the [GOAL] and then to attack
it by a first move none of the listed attempts used — an engine that finds the derivation does not go through,
or the statement implausible, says so, and that is a result to act on under summary rule (iv). At most TWO
queries of the wave may go elsewhere: to routes the main line does not descend from (set aside, not refuted,
under summary rule (ii)), or —
at most one of them — to checking one PROVED step the chain rests on that no separate query has yet checked. All
of these are attempt queries (first line 'kind: attempt')."
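
The copy step of the Closing rule amounts to the following sketch, which is not part of the substituted text.
The rule itself has the judge use cp; this Python version and its function name are hypothetical stand-ins that
also check the "kind: attempt" first line and confirm the copies match byte for byte.

```python
import filecmp
import shutil
from pathlib import Path


def write_closing_copies(run_dir, r):
    """Hypothetical helper: copy round{r}_q1.md to q2 and q3 and verify the copies."""
    q1 = Path(run_dir) / f"round{r}_q1.md"
    if q1.read_text(encoding="utf-8").splitlines()[:1] != ["kind: attempt"]:
        raise ValueError(f"{q1.name} must start with 'kind: attempt'")
    copies = [q1.with_name(f"round{r}_q{k}.md") for k in (2, 3)]
    for copy in copies:
        shutil.copyfile(q1, copy)
        # shallow=False compares file contents, not just size and timestamp
        if not filecmp.cmp(q1, copy, shallow=False):
            raise RuntimeError(f"{copy.name} differs from {q1.name}")
    return copies
```

For a full wave at, say, a cap of 10, the three closing copies leave seven queries under (c), and at most two of
those may go elsewhere.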

## DRAFT BRIEF
> Step: proof draft. Files: the problem is DIR/problem.md; your running notes are DIR/notes.md; your running
> summary of everything the attempt established is DIR/summary.md; the claims ledger is DIR/ledger.md; the
> final round's results are the newest DIR/round{R}_q*.answer.md files marked answered and not DEGENERATE in
> DIR/index.md; every earlier round's result files and DIR/extra_q*.answer.md are there to consult by name (a
> DIR/…_q{k}.partial.md file, where the index marks a query partial, is the unfinished and unverified notes of
> an engine that was cut off: leads only, nothing in it is established; and the "=== END OF ANSWER … ===" line
> that closes each finished file is bookkeeping, not mathematics).
> Read the problem, notes, summary, ledger and the final round's results first.
>
> You are directing a structured multi-round attempt at a hard mathematics problem. The rounds have concluded.
> Your job now: write DIR/proof.md containing the strongest route to the goal — the most complete argument the
> attempt found — with its full argument spelled out,{PARTIALS} plus a short note on every other route worth recording,
> and an honest statement of anything that remains a gap — a clearly-marked gap is worth more than a
> papered-over one. If the newest [GOAL] line is not PROVED — or is PROVED but not certified by two [AUDIT]
> lines and its written proof does not survive your own check — and the ledger holds, in force, a PROVED [GOAL]
> line for a different claim (a goal that was reached and then raised; if several, the most recent), then that
> proved goal is proof.md's main claim. State it as the document's theorem and write its complete argument out
> in full from the result files the ledger names for it (where the file the ledger names is a .partial.md file,
> take the text from the verify query files that carried it and whose answers certified it); it is not one of the
> lesser results. The raised goal
> comes after it, as a statement that was attempted, with whatever was established toward it, and the Status
> section says which is which. Use python3 whenever a concrete computation would confirm or kill a step: check a
> candidate identity on examples, verify a constant, test a claimed counterexample numerically. Checking beats
> believing. If one or a few targeted deep-reasoning queries would settle a load-bearing point, you may write
> them as the next unused DIR/extra_q{k}.md files (at most 3 in this step; none once DIR/extra_q10.md exists),
> each self-contained — the engine sees only that file followed by the problem statement, so include inline
> whatever it builds on and do not copy the problem into it — and say in your reply that you did; they will be
> answered and you will be invoked once more. Write DIR/proof.md in this step regardless. Rewrite
> DIR/notes.md. Reply in under 150 words.
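
The rule for choosing proof.md's main claim has three nested conditions, so a minimal sketch may help; it is
not part of the brief. It assumes the [GOAL] lines are already parsed, oldest first, into a hypothetical `Goal`
record (not the ledger's real format), and `survives_check` stands for the judge's own reading of the newest
goal's written proof.

```python
from dataclasses import dataclass


@dataclass(frozen=True)
class Goal:
    """Hypothetical view of one [GOAL] line."""
    claim: str
    proved: bool
    audits: int = 0        # [AUDIT] lines certifying this goal
    in_force: bool = True  # whether the ledger still holds this line in force


def main_claim(goals: list[Goal], survives_check: bool) -> Goal:
    """Pick the main claim. Assumption: goals is non-empty, oldest first."""
    newest = goals[-1]
    # The newest goal stands if proved and either certified twice or re-checked.
    stands = newest.proved and (newest.audits >= 2 or survives_check)
    if not stands:
        # Fall back to the most recent proved, in-force goal for another claim.
        for goal in reversed(goals[:-1]):
            if goal.proved and goal.in_force and goal.claim != newest.claim:
                return goal
    # With no fallback, the newest goal stays the main claim, gaps marked.
    return newest
```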

{PARTIALS} is empty in the SHORT tail and whenever R < ESC_ROUND; in the FULL tail with R ≥ ESC_ROUND it is
exactly (leading space included): " and — because
the newest [GOAL] line is not certified — also written out in full with their proofs, in the body (after the
theorem of an earlier proved goal, when the sentence below about a raised goal applies) and ahead of the statement
of what remains open: every PROVED result in the ledger or summary that settles a natural special case, gives an exact reformulation or reduction of the goal (state it as a theorem: 'the claim holds for all …
provided …'), or identifies the goal or its open core with a named known statement, the most general first —
for a goal the attempt did not settle, a referee judges it by the reductions and partial results it
actually establishes, so these are the document, not side notes;"
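
A minimal sketch of the substitution, showing why the leading space belongs to the value and not to the brief.
`fill_partials` is a hypothetical helper, and the value passed in the example is shortened for illustration.

```python
def fill_partials(brief: str, tail: str, r: int, esc_round: int, text: str) -> str:
    """Hypothetical helper: substitute {PARTIALS}; tail is "SHORT" or "FULL"."""
    value = text if tail == "FULL" and r >= esc_round else ""
    # str.replace leaves other braces in the brief, such as {k}, untouched.
    return brief.replace("{PARTIALS}", value)


fragment = "spelled out,{PARTIALS} plus a short note"
shortened = " and every PROVED reduction;"  # stand-in for the exact text

print(fill_partials(fragment, "SHORT", 5, 4, shortened))
# spelled out, plus a short note
print(fill_partials(fragment, "FULL", 5, 4, shortened))
# spelled out, and every PROVED reduction; plus a short note
```

`str.format` would be a poor fit here, since it raises `KeyError` on any named field it is not given.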

## REFINE BRIEF (step name {S} = refine_2, refine_3, … in order)
> Step: {S}. Files: the problem is DIR/problem.md; your running notes are DIR/notes.md; the current draft is
> DIR/proof.md; the result files are DIR/round*_q*.answer.md (every round's results) and DIR/extra_q*.answer.md,
> listed with their status in DIR/index.md (a query whose status there is "partial" has instead a
> DIR/…_q{k}.partial.md, the unfinished and unverified notes of an engine that was cut off: leads, not results;
> and the "=== END OF ANSWER … ===" line that closes each finished file is bookkeeping, not mathematics); the
> claims ledger is DIR/ledger.md and the running summary DIR/summary.md.
> Read the problem, your notes and the draft first; consult any result file by name when you need it.
>
> You are running a structured parallel attempt at a hard mathematics problem and you are between waves. Your
> job this step: make proof.md strictly better. Re-derive the weakest steps, hunt for errors as a hostile
> referee would, and use python3 to check every concrete computational claim you rely on. If one targeted
> deep-reasoning query would settle a load-bearing gap, you may write it as the next unused DIR/extra_q{k}.md
> (at most 3 in this step; none once DIR/extra_q10.md exists), self-contained — the engine sees only that file
> followed by the problem statement, so include inline whatever it builds on and do not copy the problem into
> it — and say in your reply that you did. Then rewrite DIR/proof.md in full, first saving the incoming draft as
> DIR/judge/{S}_previous_proof.md. Be honest about what remains a gap — a clearly-marked gap is worth more than
> a papered-over one. Rewrite DIR/notes.md. Reply in under 150 words.
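
The two limits on extra queries (3 per step, none once extra_q10.md exists) interact near the end of the
numbering. One possible reading, outside the brief itself, is sketched here. `next_extra_names` is
hypothetical; it assumes "next unused" means the lowest free number and that writing extra_q10.md also ends the
current step's allowance.

```python
import re


def next_extra_names(existing: list[str], wanted: int,
                     per_step: int = 3, last: int = 10) -> list[str]:
    """Hypothetical helper: file names a step may use for its extra queries."""
    # fullmatch counts query files only, not extra_q{k}.answer.md.
    matches = (re.fullmatch(r"extra_q(\d+)\.md", name) for name in existing)
    used = {int(m.group(1)) for m in matches if m}
    names = []
    k = 1
    # Assumption: stop as soon as number `last` is taken, even mid-step.
    while len(names) < min(wanted, per_step) and last not in used:
        while k in used:  # assumption: take the lowest free number
            k += 1
        names.append(f"extra_q{k}.md")
        used.add(k)
    return names


print(next_extra_names(["extra_q1.md", "extra_q1.answer.md", "extra_q2.md"], 5))
# ['extra_q3.md', 'extra_q4.md', 'extra_q5.md']
```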

## SELECT BRIEF
> Step: select routes for the commit wave. Files: the problem is DIR/problem.md; your running notes are
> DIR/notes.md; the draft proof is DIR/proof.md; the final round's results (and any earlier result file you need), per DIR/index.md (a query marked "partial" there has only unverified notes in a DIR/…_q{k}.partial.md, from an engine cut off part-way); the claims ledger DIR/ledger.md.
>
> You are running a structured parallel attempt at a hard mathematics problem; you have a draft proof document
> and the full results of the pursuit. Your job is the commit step of the protocol: any result with a concrete
> route (a named lemma chain, a specific construction) toward the goal gets a commit query at the full thinking
> budget: "Route: [the route]. Write the full rigorous proof." Plus one verify query that checks the draft
> proof's argument step by step. (If a goal was proved and a later, raised goal was not, the draft's main claim
> is the proved goal; concrete routes toward the raised goal may still be committed.)
> Select at most {MAX_COMMIT} routes worth committing (fewer is fine — only routes with something concrete).
> For each, write the query as DIR/r3_q1.md, DIR/r3_q2.md, …, with the route's actual content included (not a
> reference to it — the engine sees nothing but the query file followed by the problem statement). Do NOT copy
> the problem statement into any query. Also write exactly one DIR/r3_verify.md containing the complete
> current draft proof (copied in full from DIR/proof.md with the shell — cat —, not retyped) and asking for a step-by-step check: for every
> inequality, interchange, cited result and "it follows that", does it actually follow as written; list every
> error or gap in order of severity and say explicitly whether the main claim is proved.
> Use python3 if a quick computation would settle which routes are real. Rewrite DIR/notes.md. Reply in under
> 100 words with the list of files written.
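
The files this step leaves behind can be checked mechanically. The sketch here is not part of the brief;
`select_violations` is hypothetical and assumes the run directory has been read into a name-to-bytes mapping
that includes problem.md and proof.md.

```python
import re


def select_violations(files: dict[str, bytes], max_commit: int) -> list[str]:
    """Hypothetical check of the select step's output (empty list if clean)."""
    commits = sorted(n for n in files if re.fullmatch(r"r3_q\d+\.md", n))
    problems = []
    if len(commits) > max_commit:
        problems.append("too many commit queries")
    verify = files.get("r3_verify.md")
    if verify is None:
        problems.append("r3_verify.md missing")
    elif files["proof.md"] not in verify:
        # A cat copy is byte-exact; a retyped draft would likely fail this.
        problems.append("draft not copied verbatim")
    # Catches verbatim copies of the problem only, not paraphrases.
    statement = files["problem.md"].strip()
    for name in commits:
        if statement and statement in files[name]:
            problems.append(f"{name} copies the problem")
    return problems
```

The problem-statement test skips r3_verify.md on purpose, since the draft it carries may itself quote the
problem.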

## FINALIZE BRIEF
> Step: finalize. Files: the problem is DIR/problem.md; your running notes are DIR/notes.md; the draft proof
> that went into the commit wave is DIR/proof.md; the commit-wave results are DIR/r3_q*.answer.md and the
> verify query's report is DIR/r3_verify.answer.md (DIR/index.md says which exist; if none exist, finalize from
> the draft; a query the index marks "partial" has instead a DIR/r3_q{k}.partial.md or DIR/r3_verify.partial.md,
> the unfinished notes of an engine that was cut off — unverified, so a proof in one is a lead to check, not a
> result, and the gaps a cut-off verify report lists are still worth checking, though the absence of its final
> verdict tells you nothing either way; the "=== END OF ANSWER … ===" line closing each finished file is bookkeeping); the claims ledger is
> DIR/ledger.md. Read all of these.
>
> You are running a structured parallel attempt at a hard mathematics problem. The commit wave has returned.
> Your job is the final step of the protocol: assemble the final proof.md from the best commit result (or from
> the draft if no commit query produced better). Iterate: if the verify query found gaps, repair what is
> repairable from the material you have; use python3 to check every concrete computational claim you rely on.
> Be honest in the final document about anything that remains a gap; a clearly marked gap is worth more than a
> papered-over one. The final document must state the problem's answer and give the complete argument, then a
> short section "Status" saying plainly whether the main claim is fully proved and listing anything that
> remains a gap, and a short section "Other routes" on anything else worth recording{PARTIALS_FIN}. If the
> newest [GOAL] line is not PROVED (or is PROVED but not certified by two [AUDIT] lines and its written proof
> does not survive the verify report and your repairs), and the ledger holds, in force, a PROVED [GOAL] line for
> a different claim (the goal was raised after being reached; if several, the most recent), then the main claim
> is that proved goal, stated and proved as the document's theorem, not presented as a lesser result. The raised
> goal is reported after it as attempted, not as a gap in the main claim, and the Status section says plainly
> which claim is the main claim and that the raised goal was not reached. proof.md is read on its
> own by a referee who cannot open any other file in this directory: never cite run files (r*_q*, extra_q*,
> *.answer.md, the verify report, notes, scripts) in it; write every relied-on argument out in full in
> proof.md, rewriting it from the worker files if needed. Save the incoming draft
> as DIR/judge/finalize_previous_proof.md first, then write the final DIR/proof.md. Rewrite DIR/notes.md. Reply
> in under 200 words: first a line beginning exactly "MAIN CLAIM: PROVED" or "MAIN CLAIM: NOT PROVED" (your
> Status section's verdict on proof.md's main claim as defined above; PROVED here means the document's main
> result — a proof, or a disproof, of that claim — is complete), then on the same line a dash and that main
> claim in one clause, then that Status paragraph.
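
Two requirements of this step have a fixed shape: the verdict line of the reply and the ban on citing run files
in proof.md. A minimal sketch of both, outside the brief and with hypothetical function names. It assumes
"a dash" may be a hyphen, an en dash or an em dash, and its file patterns are an illustrative subset.

```python
import re

# Assumption: any of the three dash characters separates verdict and claim.
VERDICT = re.compile(r"MAIN CLAIM: (PROVED|NOT PROVED)\s*[-\u2013\u2014]\s*(\S.*)")
# Assumption: these patterns cover the common run-file names, not all of them.
RUN_FILE = re.compile(
    r"\br(?:ound)?\d+_q\d+|\bextra_q\d+|\br3_verify|\.answer\.md|\.partial\.md|\bnotes\.md"
)


def parse_verdict(reply: str) -> tuple[bool, str]:
    """Return (proved, claim) from the reply's first line, or raise ValueError."""
    first_line = reply.partition("\n")[0]
    m = VERDICT.match(first_line)  # match() anchors at the start of the line
    if m is None:
        raise ValueError("first line is not a MAIN CLAIM verdict")
    return m.group(1) == "PROVED", m.group(2).strip()


def run_file_citations(proof: str) -> list[str]:
    """List fragments of proof.md that look like references to run files."""
    return RUN_FILE.findall(proof)
```

A citation in words, such as "the verify report", passes the pattern, so an empty list is not a guarantee.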

{PARTIALS_FIN} is empty in the SHORT tail and whenever R < ESC_ROUND; in the FULL tail with R ≥ ESC_ROUND it is
exactly (leading space included): " (routes
only sketched or not pursued — whereas every PROVED reduction, reformulation or special case that bears on the
goal belongs in the body, written out in full, the most general first)"
