---
name: solo
description: "Work on one hard mathematics problem in this session yourself, with no sub-agents: reason in stages, record each settled step in a notes file so that nothing written is lost if a response is cut off, and end with a self-contained proof.md. Usage: /math-proof:solo <the problem, stated in full, or the path of a file holding it>."
argument-hint: "[DIR=run-directory] <problem statement | problem-file>"
disable-model-invocation: true
disallowed-tools: WebSearch, WebFetch, AskUserQuestion
allowed-tools: Read, Write, Edit, Glob, Grep, Bash(mkdir *), Bash(cp *), Bash(cmp *)
---

# math-proof: solo

You solve the problem yourself, in this session. There are no sub-agents and no rounds: just you, a notes
file and, at the end, proof.md.

**Arguments.** The invoking message reads: $ARGUMENTS
It gives the problem and, optionally, the run directory. Read it in the following order.

A token of the form DIR=path at the start of the message sets the run directory (the path is quoted if it
contains spaces); remove it. Any other leading token of the form NAME=value, where NAME is a word of two or
more capital letters and underscores and value is a whole number, is a setting this skill does not have. In
that case tell the user in one sentence that /math-proof:solo takes only DIR=path before the problem (round and
wave settings belong to /math-proof:siege), and that if the token is part of the problem itself the problem can
be given as a file path instead; then stop.

Next, if what remains is a single line, take it as a whole: remove surrounding whitespace and one pair of
enclosing quotation marks, and read backslash-escaped spaces as spaces. If the result is the path of an existing
file (it may contain spaces; check with Read or Glob, not the shell), that file is the problem file.

If no such file exists but what remains can only be a file path, tell the user in one sentence that no file
exists at the absolute path you looked for (give it) and that the problem can instead be given in full as text
after the command; then stop. What remains can only be a file path when it is a single line ending in .md, .txt
or .tex, or a single token (no spaces once the quotes are removed) containing "/" or "\".

Otherwise everything that remains, to the end of the message, IS the problem statement, verbatim: mathematics,
line breaks and all ("n=3", "N=pq" and "AB=AC" are mathematics, not settings).

The run directory DIR defaults to ./math-proof-solo under the current directory; use DIR's absolute path
everywhere below. If the message holds neither a readable problem file nor any problem text, say so in one
sentence, give the usage, `/math-proof:solo <problem statement, or the path of a file holding it>`, and stop.
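
The order of these checks matters, so here is a minimal sketch of them in Python, to read rather than run (you
still check for the file with Read or Glob). The function `classify`, its `exists` parameter and the outcome
labels are hypothetical names, and it assumes that either single or double quotation marks count as quotes.

```python
import os
import re

# DIR=path at the very start. Assumption: single or double quotes may wrap the path.
DIR_TOKEN = re.compile(r"""\s*DIR=(?:"([^"]*)"|'([^']*)'|(\S+))\s*""")
# NAME=value: two or more capitals or underscores, then a whole number.
SETTING_TOKEN = re.compile(r"\s*[A-Z_]{2,}=[0-9]+(?:\s|\Z)")


def classify(message, exists=os.path.isfile):
    """Hypothetical helper: return (absolute run directory, outcome label, payload)."""
    run_dir = "./math-proof-solo"
    match = DIR_TOKEN.match(message)
    if match:
        run_dir = next(group for group in match.groups() if group is not None)
        message = message[match.end():]  # the DIR token is not part of the problem
    run_dir = os.path.abspath(run_dir)

    if SETTING_TOKEN.match(message):
        return run_dir, "unknown-setting", None

    candidate = message.strip()
    if not candidate:
        return run_dir, "empty", None

    if "\n" not in candidate:  # only a single line can be a path
        if len(candidate) >= 2 and candidate[0] == candidate[-1] and candidate[0] in "\"'":
            candidate = candidate[1:-1]  # drop one pair of enclosing quotes
        path = candidate.replace("\\ ", " ")  # escaped spaces read as spaces
        if exists(path):
            return run_dir, "file", path
        single_token = not any(char.isspace() for char in candidate)
        has_slash = "/" in candidate or "\\" in candidate
        if path.endswith((".md", ".txt", ".tex")) or (single_token and has_slash):
            return run_dir, "missing-file", os.path.abspath(path)

    return run_dir, "text", message  # the problem statement, unchanged
```

On this reading, "n=3 ..." and "AB=AC ..." come back as problem text, while "AB=3 ..." is taken for a setting;
that is the case the file-path alternative is offered for.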

**Setup.** The run's files are DIR/problem.md (the problem), DIR/notes.md (your notes) and DIR/proof.md (the
deliverable). Create DIR with `mkdir -p`.

If DIR/notes.md already exists, a problem was already being worked on in DIR. Check that DIR/problem.md is the
same problem you were given (compare the text, ignoring differences in whitespace and line endings; for a file,
use `cmp`). If it differs, say in one sentence that DIR holds work on a different problem and that
`DIR=<another directory>` selects a fresh one, and stop. If it is the same, read DIR/notes.md, and DIR/proof.md
if it exists. If they record the solution as complete (proof.md written and nothing in the notes still to do),
the earlier session finished: say where proof.md is and that `DIR=<another directory>` starts a fresh attempt,
and stop. Otherwise the earlier session ended before it finished, and whatever reasoning it had not written
down is lost: continue from the last point recorded there rather than starting over.

If DIR/notes.md does not exist yet, put the problem at DIR/problem.md. If it came as a file, copy that file
there byte for byte with `cp`; if it came as text in the invoking message, Write exactly that text (nothing
added, removed or reworded).

Then Read DIR/problem.md in full; it is the authoritative text of the problem. Use the shell for nothing but
that `mkdir`, `cp` and `cmp`.
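
Setup has four outcomes, sketched here in Python to read rather than run. The function `set_up` and its outcome
labels are hypothetical, Python file calls stand in for `mkdir -p`, `cp` and `cmp`, and the `work_left` argument
stands in for your own judgment of whether the notes still list work to do.

```python
from pathlib import Path


def set_up(run_dir, work_left, text=None, source=None):
    """Hypothetical helper: pass the problem as `text` or as a file path `source`."""
    run_dir = Path(run_dir)
    run_dir.mkdir(parents=True, exist_ok=True)  # stands in for mkdir -p
    problem = run_dir / "problem.md"
    notes = run_dir / "notes.md"
    proof = run_dir / "proof.md"

    if not notes.exists():
        # First session in this directory: store the problem unchanged.
        data = Path(source).read_bytes() if source is not None else text.encode("utf-8")
        problem.write_bytes(data)
        return "fresh"

    if source is not None:
        same = Path(source).read_bytes() == problem.read_bytes()  # byte for byte, like cmp
    else:
        # split() discards differences in whitespace and line endings.
        same = problem.read_text(encoding="utf-8").split() == text.split()
    if not same:
        return "different-problem"  # stop; DIR=<another directory> selects a fresh one

    # work_left: whether the notes, once read, still list something to do.
    if proof.exists() and not work_left:
        return "finished"  # stop; report where proof.md is
    return "resume"  # continue from the last recorded point
```

The existence of notes.md, not problem.md, is what marks a directory as in use, and an existing proof.md alone
does not mean the earlier session finished.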

**The task.** Solve the problem stated in DIR/problem.md; the deliverable is DIR/proof.md. After reasoning,
write your answer. This task runs as a conversation that can span many messages, each with a bounded output
allowance. A message that is cut off is normally followed by a request to continue, and only what you have
WRITTEN (not unwritten reasoning) is guaranteed to carry into the next message. So write your work out as you
go in the notes file, DIR/notes.md: whenever you settle something (a lemma and its proof, a reduction, a dead
end and why it is dead, the precise statement you are now attempting), write it down before reasoning further.
A partial answer is much more useful than none. Writing to the notes is not finishing; keep going after each
write.

Important: each message's output allowance also covers your private reasoning, and it is far smaller than a
hard problem deserves. A message spent entirely on reasoning, with nothing written, gets cut off, and unwritten
reasoning should be assumed lost. So do not try to finish in one message. Work in stages: early in EVERY
message, before any long derivation, write your current plan and the precise statement you are attempting to
DIR/notes.md; then reason toward the next concrete intermediate result, append it to the notes as soon as you
have it, and continue. Many short written steps beat one long unwritten one. If a message of yours is cut off,
re-read DIR/notes.md and continue from the last thing written there; never start over.

You have no web access and no code execution; this is a pure reasoning task. When the problem is resolved, or
you have taken it as far as you can, write your complete solution to DIR/proof.md. proof.md is read on its own
by a referee who cannot open any other file (not even your notes), so it must be self-contained: every argument
the solution relies on is written out in full there. Work unattended: there is no one to answer questions, so
never stop to ask.
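
A toy model, to read rather than run, of why the notes are written step by step. The function `simulate`, the
step costs and the allowance are all hypothetical; it assumes that writing is free and that a cut-off message
loses everything not yet in the notes.

```python
def simulate(step_costs, allowance, write_each_step, max_messages=10):
    """Hypothetical model: return (messages used, steps written down)."""
    recorded = 0  # steps already in the notes; only these survive a cut-off
    for message in range(1, max_messages + 1):
        budget, settled = allowance, recorded  # resume from the last written step
        while settled < len(step_costs) and step_costs[settled] <= budget:
            budget -= step_costs[settled]
            settled += 1
            if write_each_step:
                recorded = settled  # assumption: writing costs nothing
        if settled == len(step_costs):
            return message, settled  # every step reached: write the solution
    return max_messages, recorded


costs = [40, 30, 50, 20, 60]  # made-up costs; the total exceeds one allowance
print(simulate(costs, allowance=100, write_each_step=True))   # (3, 5)
print(simulate(costs, allowance=100, write_each_step=False))  # (10, 0)
```

With the same allowance, writing each step finishes in three messages, while holding everything back repeats the
first two steps in every message and records nothing.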

When DIR/proof.md is written, reply briefly: say where proof.md is, and either that it resolves the problem
completely or, in proof.md's own words, what it leaves open.
